---
title: Action URLs
url: https://platform.claude.com/docs/en/api/user_profiles/action_urls
---

# Action URLs

## Create Action URL

**POST** `/v1/user_profiles/{user_profile_id}/action_urls`

Create a link that sends the profile's end customer to the Verification Portal.

See [Send an end customer a link to the Verification Portal](https://platform.claude.com/docs/en/manage-claude/user-profiles-verification-portal?sdk=http) for when to create the link and what the end customer sees.

### Path parameters

- `user_profile_id: string`

  The ID of the user profile the action is for (`uprof_...`).
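
A minimal sketch of substituting `user_profile_id` into the path, with a local check for the `uprof_` prefix. The helper name `action_urls_endpoint` and the ID `uprof_example123` are hypothetical, and the check assumes every profile ID starts with `uprof_`.

```bash
# Hypothetical helper: print the endpoint URL for a user profile ID.
action_urls_endpoint() {
  case "$1" in
    # Assumption: a valid ID is "uprof_" followed by at least one character.
    uprof_?*) printf 'https://api.anthropic.com/v1/user_profiles/%s/action_urls\n' "$1" ;;
    *) echo "not a user profile ID: $1" >&2; return 1 ;;
  esac
}

# "uprof_example123" is a made-up ID used only for illustration.
action_urls_endpoint "uprof_example123"
```

The check catches an empty variable or an ID of the wrong kind before any request is sent. It cannot tell whether the profile exists.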

### Headers

- `"anthropic-version": optional string`

  The version of the Claude API you want to use.

  See [versioning and version history](https://platform.claude.com/docs/en/api/versioning?sdk=http) for details.

- `"anthropic-workspace-id": optional string`

  Selects the Workspace for this request. The value is a Workspace ID (for example, `wrkspc_011CZkZaBF1tNoB5wlCeusgy`).

  Needed only for credentials that can act on more than one Workspace. If the credential belongs to a single Workspace, you can omit the header; if you send it, the value must match that Workspace.
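
One way to send `anthropic-workspace-id` only when it is needed is sketched here. The helper name `api_headers` is hypothetical, and the version value is copied from the curl examples on this page.

```bash
# Hypothetical helper: print one header per line.
# $1 (optional): Workspace ID, for credentials that span several Workspaces.
api_headers() {
  echo 'anthropic-version: 2026-10-21'
  # Leave the header out entirely when no Workspace ID is given.
  if [ -n "${1:-}" ]; then
    printf 'anthropic-workspace-id: %s\n' "$1"
  fi
}

api_headers                                    # single-Workspace credential
api_headers "wrkspc_011CZkZaBF1tNoB5wlCeusgy"  # multi-Workspace credential
```

curl 7.55.0 and later can read headers from a file with `-H @file`, so in bash the output can be passed as `-H @<(api_headers "$WORKSPACE_ID")`, where `WORKSPACE_ID` is a hypothetical variable.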

### Body parameters

- `action: UserProfileAction`

  The action that the person who opens the URL takes.

  - `UserProfileEnrollEndUserAction object`

    The end user whom the profile represents enrolls in a program.

    - `type: "enroll_end_user"`
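
The request body nests `type` inside `action`. A minimal sketch of building it, assuming a hypothetical helper `action_body` that accepts only the action type listed on this page:

```bash
# Hypothetical helper: print the JSON request body for an action type.
action_body() {
  case "$1" in
    # The only action type documented on this page.
    enroll_end_user) printf '{"action":{"type":"%s"}}\n' "$1" ;;
    *) echo "unsupported action type: $1" >&2; return 1 ;;
  esac
}

action_body enroll_end_user  # prints {"action":{"type":"enroll_end_user"}}
```

Because only a known literal reaches `printf`, the value needs no JSON escaping.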

### Returns

- `UserProfileActionURL object`

  A URL to give to the person who takes the requested action.

  - `type: "user_profile_action_url"`

    Object type. Always `user_profile_action_url`.

  - `expires_at: string`

    When the URL stops working, in RFC 3339 format.

    format: date-time

  - `url: string`

    The URL to give to the person who takes the action. Anyone who holds it can open it until `expires_at`.
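
Before handing out a stored link, a caller may want to compare `expires_at` with the current time. This sketch assumes GNU `date` (for `-d`) and treats the link as expired at the exact `expires_at` instant, which this page does not specify. The helper name `action_url_is_live` is hypothetical.

```bash
# Hypothetical helper: exit 0 if live, 1 if expired, 2 if the timestamp is unparsable.
# $1: expires_at (RFC 3339)
# $2 (optional): current time in Unix seconds, defaults to the system clock
action_url_is_live() {
  # Assumption: GNU date, which parses the timestamp and applies its UTC offset.
  expires_epoch=$(date -d "$1" +%s) || return 2
  now_epoch=${2:-$(date +%s)}
  # Assumption: the link no longer works at the exact expires_at instant.
  [ "$now_epoch" -lt "$expires_epoch" ]
}

# Check against a fixed "now" so the result does not depend on the clock.
now=$(date -d "2026-03-15T10:00:00Z" +%s)
if action_url_is_live "2026-03-15T10:15:00Z" "$now"; then
  echo "live"
else
  echo "create a new URL"
fi
```

Converting to Unix seconds, rather than comparing strings, keeps the check correct if a timestamp carries an offset other than `Z`.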

### Example

```bash
# Requires USER_PROFILE_ID and ANTHROPIC_API_KEY. With -d, curl sends a POST.
curl "https://api.anthropic.com/v1/user_profiles/$USER_PROFILE_ID/action_urls" \
    -H 'Content-Type: application/json' \
    -H 'anthropic-version: 2026-10-21' \
    -H "Authorization: Bearer $ANTHROPIC_API_KEY" \
    -d '{
      "action": {
        "type": "enroll_end_user"
      }
    }'
```

#### Response (200)

```json
{
  "expires_at": "2026-03-15T10:15:00Z",
  "type": "user_profile_action_url",
  "url": "https://platform.claude.com/user-profiles/enrollment/M3J0bGJxZ2ppMnptbnB1"
}
```
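
A dependency-free sketch of reading `url` and `expires_at` from this response. The helper name `json_string_field` is hypothetical, and it assumes a flat object whose string values contain no escape sequences and sit on the same line as their keys.

```bash
# The sample response; in practice, capture the output of curl.
response='{
  "expires_at": "2026-03-15T10:15:00Z",
  "type": "user_profile_action_url",
  "url": "https://platform.claude.com/user-profiles/enrollment/M3J0bGJxZ2ppMnptbnB1"
}'

# Hypothetical helper: print the string value of key $1 from JSON on stdin.
# Assumption: flat object, no escape sequences. This is not a JSON parser.
json_string_field() {
  sed -n "s/.*\"$1\"[[:space:]]*:[[:space:]]*\"\([^\"]*\)\".*/\1/p"
}

url=$(printf '%s\n' "$response" | json_string_field url)
expires_at=$(printf '%s\n' "$response" | json_string_field expires_at)

# Print only the expiry: anyone who holds the URL can open it.
echo "link expires at $expires_at"
```

Where `jq` is available, `jq -r .url` is the more robust choice. Since possession of the URL is enough to open it, keeping it out of logs is a reasonable precaution.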

### Example (Google Cloud, Anthropic managed)

```bash
# Requires ANTHROPIC_GOOGLE_CLOUD_PROJECT, USER_PROFILE_ID, and
# Application Default Credentials configured for gcloud.
curl "https://claude.googleapis.com/v1/projects/$ANTHROPIC_GOOGLE_CLOUD_PROJECT/locations/global/claudeOrganization/invoke/v1/user_profiles/$USER_PROFILE_ID/action_urls" \
    -H 'Content-Type: application/json' \
    -H 'anthropic-version: 2026-10-21' \
    -H "Authorization: Bearer $(gcloud auth application-default print-access-token)" \
    -d '{
      "action": {
        "type": "enroll_end_user"
      }
    }'
```
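
The two curl examples differ only in the base URL and the source of the bearer token. A minimal sketch that wraps both, where the function name `create_action_url` and the target labels `anthropic` and `gcp` are hypothetical:

```bash
# Hypothetical wrapper around the two requests.
# $1: target label, "anthropic" or "gcp" (made-up names)
# $2: user profile ID
create_action_url() {
  case "$1" in
    anthropic)
      base="https://api.anthropic.com"
      token="$ANTHROPIC_API_KEY"
      ;;
    gcp)
      base="https://claude.googleapis.com/v1/projects/$ANTHROPIC_GOOGLE_CLOUD_PROJECT/locations/global/claudeOrganization/invoke"
      token=$(gcloud auth application-default print-access-token) || return 1
      ;;
    *)
      echo "unknown target: $1" >&2
      return 1
      ;;
  esac

  # --fail turns HTTP statuses of 400 and above into a nonzero exit code.
  curl --fail --silent --show-error "$base/v1/user_profiles/$2/action_urls" \
      -H 'Content-Type: application/json' \
      -H 'anthropic-version: 2026-10-21' \
      -H "Authorization: Bearer $token" \
      -d '{"action":{"type":"enroll_end_user"}}'
}
```

For example, `create_action_url gcp "$USER_PROFILE_ID"` would send the Google Cloud request and print the response body.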

## Domain types

### User Profile Action

- `UserProfileAction = UserProfileEnrollEndUserAction`

  The action that the person who opens the URL takes, discriminated by `type`.

  - `UserProfileEnrollEndUserAction object`

    The end user whom the profile represents enrolls in a program.

    - `type: "enroll_end_user"`

### User Profile Action URL

- `UserProfileActionURL object`

  A URL to give to the person who takes the requested action.

  - `type: "user_profile_action_url"`

    Object type. Always `user_profile_action_url`.

  - `expires_at: string`

    When the URL stops working, in RFC 3339 format.

    format: date-time

  - `url: string`

    The URL to give to the person who takes the action. Anyone who holds it can open it until `expires_at`.

### User Profile Enroll End User Action

- `UserProfileEnrollEndUserAction object`

  The end user whom the profile represents enrolls in a program.

  - `type: "enroll_end_user"`