---
title: Create Action URL
url: https://platform.claude.com/docs/en/api/user_profiles/action_urls/create
---

# Create Action URL

**POST** `/v1/user_profiles/{user_profile_id}/action_urls`

Create a link that sends the profile's end customer to the Verification Portal.

See [Send an end customer a link to the Verification Portal](https://platform.claude.com/docs/en/manage-claude/user-profiles-verification-portal?sdk=http) for when to create the link and what the end customer sees.

## Path parameters

- `user_profile_id: string`

  The ID of the user profile the action is for (`uprof_...`).
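
As a minimal sketch, the path parameter can be substituted into the endpoint after a quick prefix check. The helper name `action_urls_endpoint` and the ID `uprof_example` are hypothetical, and the check assumes that every profile ID starts with `uprof_`.

```bash
# Hypothetical helper: print the action_urls endpoint for a profile ID.
# Assumption: valid IDs start with "uprof_" followed by at least one character.
action_urls_endpoint() {
  case "$1" in
    uprof_?*)
      printf 'https://api.anthropic.com/v1/user_profiles/%s/action_urls\n' "$1"
      ;;
    *)
      echo "expected a uprof_... ID, got: $1" >&2
      return 1
      ;;
  esac
}

# "uprof_example" is a placeholder, not a real profile ID.
action_urls_endpoint "uprof_example"
# prints https://api.anthropic.com/v1/user_profiles/uprof_example/action_urls
```

The prefix check only catches obvious mistakes, such as passing a Workspace ID. It does not confirm that the profile exists.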

## Headers

- `"anthropic-version": optional string`

  The version of the Claude API you want to use.

  Read more about versioning and our version history in the [versioning documentation](https://platform.claude.com/docs/en/api/versioning?sdk=http).

- `"anthropic-workspace-id": optional string`

  Selects the Workspace for this request. The value is a Workspace ID (for example, `wrkspc_011CZkZaBF1tNoB5wlCeusgy`).

  Only needed for credentials that can act on more than one Workspace. A credential that belongs to a specific Workspace may omit it; if sent, it must match that Workspace.
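
One way to handle the optional Workspace header is to emit it only when a Workspace ID is supplied. This is a sketch: the helper name `request_headers` and the key `example-key` are hypothetical, and the version and authorization values are copied from the examples on this page.

```bash
# Hypothetical helper: print one request header per line.
# $1 = credential, $2 = optional Workspace ID.
request_headers() {
  printf 'Content-Type: application/json\n'
  printf 'anthropic-version: 2026-10-21\n'
  printf 'Authorization: Bearer %s\n' "$1"
  # Send the Workspace header only when a non-empty ID was passed.
  if [ -n "${2:-}" ]; then
    printf 'anthropic-workspace-id: %s\n' "$2"
  fi
}

# "example-key" is a placeholder, not a real credential.
request_headers "example-key" "wrkspc_011CZkZaBF1tNoB5wlCeusgy"
```

With curl 7.55.0 or later, you can pipe this output into `curl -H @-`, which reads one header per line from standard input.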

## Body parameters

- `action: UserProfileAction`

  The action that the person who opens the URL takes.

  - `UserProfileEnrollEndUserAction object`

    The end user whom the profile represents enrolls in a program.

    - `type: "enroll_end_user"`
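
The request body nests the action's `type` inside an `action` object. The sketch below builds that body. The helper name `action_body` is hypothetical, and it assumes `enroll_end_user`, the only type listed on this page, is the only one you want to allow.

```bash
# Hypothetical helper: print the JSON body for a given action type.
# Assumption: only the action type documented on this page is accepted.
action_body() {
  case "$1" in
    enroll_end_user)
      printf '{"action":{"type":"%s"}}\n' "$1"
      ;;
    *)
      echo "unknown action type: $1" >&2
      return 1
      ;;
  esac
}

action_body enroll_end_user
# prints {"action":{"type":"enroll_end_user"}}
```

Because the helper accepts only a fixed value, the string needs no JSON escaping.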

## Returns

- `UserProfileActionURL object`

  A URL to give to the person who takes the requested action.

  - `type: "user_profile_action_url"`

    Object type. Always `user_profile_action_url`.

  - `expires_at: string`

    When the URL stops working, in RFC 3339 format.

    format: date-time

  - `url: string`

    The URL to give to the person who takes the action. Anyone who holds it can open it until `expires_at`.
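
If you store a URL before sending it, you may want to check `expires_at` first. This sketch assumes the timestamp has the UTC form `YYYY-MM-DDTHH:MM:SSZ` used in the sample response. RFC 3339 also allows offsets and fractional seconds, which the hypothetical helper `link_is_live` rejects rather than parses.

```bash
# Hypothetical helper: succeed only if the URL has not yet expired.
# $1 = expires_at, $2 = optional current UTC time as YYYYMMDDHHMMSS.
link_is_live() {
  # Assumption: expires_at is in UTC with whole seconds; reject other forms.
  case "$1" in
    ????-??-??T??:??:??Z) ;;
    *) echo "unsupported timestamp format: $1" >&2; return 2 ;;
  esac
  # Keep only the digits so both times compare as 14-digit integers.
  expires=$(printf '%s' "$1" | tr -cd '0-9')
  now=${2:-$(date -u +%Y%m%d%H%M%S)}
  [ "$now" -lt "$expires" ]
}

# Use a fixed "now" 15 minutes before expiry so the result is reproducible.
if link_is_live "2026-03-15T10:15:00Z" 20260315100000; then
  echo "still valid"
else
  echo "create a new URL"
fi
# prints still valid
```

An unrecognized format takes the `else` branch, so the caller creates a new URL instead of sending one that may have expired.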

## Example

```bash
# Set USER_PROFILE_ID (uprof_...) and ANTHROPIC_API_KEY before running.
curl "https://api.anthropic.com/v1/user_profiles/$USER_PROFILE_ID/action_urls" \
    -H 'Content-Type: application/json' \
    -H 'anthropic-version: 2026-10-21' \
    -H "Authorization: Bearer $ANTHROPIC_API_KEY" \
    -d '{
          "action": {
            "type": "enroll_end_user"
          }
        }'
```

### Response (200)

```json
{
  "expires_at": "2026-03-15T10:15:00Z",
  "type": "user_profile_action_url",
  "url": "https://platform.claude.com/user-profiles/enrollment/M3J0bGJxZ2ppMnptbnB1"
}
```
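
To pull `url` and `expires_at` out of this response in a script, a dependency-free sketch might look like the following. The helper name `json_field` is hypothetical. It assumes a flat object whose values are strings with no escaped quotes, as in the sample, and it is not a general JSON parser.

```bash
# Hypothetical helper: print the string value of key $1 from JSON on stdin.
# Assumption: flat object, string values, no escaped quotes.
json_field() {
  sed -n "s/.*\"$1\": *\"\([^\"]*\)\".*/\1/p"
}

# The sample response, standing in for the output of curl.
response='{
  "expires_at": "2026-03-15T10:15:00Z",
  "type": "user_profile_action_url",
  "url": "https://platform.claude.com/user-profiles/enrollment/M3J0bGJxZ2ppMnptbnB1"
}'

url=$(printf '%s\n' "$response" | json_field url)
expires_at=$(printf '%s\n' "$response" | json_field expires_at)
echo "Link expires at $expires_at"
# prints Link expires at 2026-03-15T10:15:00Z
```

Where `jq` is available, `jq -r .url` is more robust. Because anyone who holds the URL can open it, avoid writing it to shared logs.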

## Example (Google Cloud, Anthropic managed)

```bash
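# Set ANTHROPIC_GOOGLE_CLOUD_PROJECT and USER_PROFILE_ID before running.
# The access token comes from your gcloud Application Default Credentials.
curl "https://claude.googleapis.com/v1/projects/$ANTHROPIC_GOOGLE_CLOUD_PROJECT/locations/global/claudeOrganization/invoke/v1/user_profiles/$USER_PROFILE_ID/action_urls" \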
    -H 'Content-Type: application/json' \
    -H 'anthropic-version: 2026-10-21' \
    -H "Authorization: Bearer $(gcloud auth application-default print-access-token)" \
    -d '{
          "action": {
            "type": "enroll_end_user"
          }
        }'
```