---
title: Delete User Profile
url: https://platform.claude.com/docs/en/api/user_profiles/delete
---

# Delete User Profile

**DELETE** `/v1/user_profiles/{user_profile_id}`

Delete a user profile, for example when the end customer closes their account.

Before you delete a profile, stop sending its ID in requests. See the [User profiles guide](https://platform.claude.com/docs/en/manage-claude/user-profiles?sdk=http#delete-a-profile) for what happens after a profile is deleted.

## Path parameters

- `user_profile_id: string`

  The ID of the user profile to delete (`uprof_...`).
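
An empty or malformed ID produces the wrong request path, so a script may want to check the `uprof_` prefix before building the URL. The following is a minimal sketch: `user_profile_url` is a hypothetical helper, not part of the API, and it assumes that a local prefix check is enough (the server still decides whether the ID exists).

```bash
# Hypothetical helper: print the request URL for a user profile ID.
# Assumption: only the documented "uprof_" prefix is checked locally.
user_profile_url() {
  case "${1:-}" in
    # The prefix must be followed by at least one character.
    uprof_?*) printf 'https://api.anthropic.com/v1/user_profiles/%s\n' "$1" ;;
    *)
      printf 'expected an ID starting with uprof_, got: "%s"\n' "${1:-}" >&2
      return 1
      ;;
  esac
}

user_profile_url "uprof_011CZkZCu8hGbp5mYRQgUmz9"
# prints https://api.anthropic.com/v1/user_profiles/uprof_011CZkZCu8hGbp5mYRQgUmz9
```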

## Headers

- `"anthropic-version": optional string`

  The version of the Claude API you want to use.

  Read more about [versioning and our version history](https://platform.claude.com/docs/en/api/versioning?sdk=http).

- `"anthropic-workspace-id": optional string`

  Selects the Workspace for this request. The value is a Workspace ID (for example, `wrkspc_011CZkZaBF1tNoB5wlCeusgy`).

  This header is needed only for credentials that can act on more than one Workspace. A credential that belongs to a specific Workspace may omit the header; if the header is sent, its value must match that Workspace.
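
One way to handle the optional Workspace header is to send it only when a Workspace ID has been configured. This is a sketch under stated assumptions: the function `delete_user_profile` and the variable `WORKSPACE_ID` are hypothetical names, and the version and authorization headers are copied from this page's `curl` example.

```bash
# Hypothetical wrapper around the DELETE request.
# Assumption: WORKSPACE_ID is set only for multi-Workspace credentials.
delete_user_profile() {
  local profile_id="$1"

  # Reuse the positional parameters as the list of curl options.
  set -- -X DELETE \
    -H 'anthropic-version: 2026-10-21' \
    -H "Authorization: Bearer $ANTHROPIC_API_KEY"

  # Append the Workspace header only when a value is available.
  if [ -n "${WORKSPACE_ID:-}" ]; then
    set -- "$@" -H "anthropic-workspace-id: $WORKSPACE_ID"
  fi

  curl "https://api.anthropic.com/v1/user_profiles/$profile_id" "$@"
}
```

With `WORKSPACE_ID` unset, `delete_user_profile "$USER_PROFILE_ID"` omits the header, which suits a credential that belongs to a single Workspace.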

## Returns

- `DeletedUserProfile object`

  - `type: "user_profile_deleted"`

    Object type. Always `user_profile_deleted`.

  - `user_profile_id: string`

    Identifier of the deleted user profile, prefixed `uprof_`.

  - `id: string`

    **Deprecated**: Use `user_profile_id` instead; `id` always has the same value.

    Identifier of the deleted user profile, prefixed `uprof_`.

## Example

```bash
curl "https://api.anthropic.com/v1/user_profiles/$USER_PROFILE_ID" \
    -X DELETE \
    -H 'anthropic-version: 2026-10-21' \
    -H "Authorization: Bearer $ANTHROPIC_API_KEY"
```

### Response (200)

```json
{
  "id": "uprof_011CZkZCu8hGbp5mYRQgUmz9",
  "type": "user_profile_deleted",
  "user_profile_id": "uprof_011CZkZCu8hGbp5mYRQgUmz9"
}
```
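
A caller can confirm the deletion by checking `type` and `user_profile_id`, rather than the deprecated `id` field. The sketch below is one possible approach: `json_field` and `confirm_deleted` are hypothetical helpers, and they assume a flat response with plain string values like the one shown above.

```bash
# Hypothetical helper: print the string value of key $1 in the JSON text $2.
# Assumption: flat JSON whose values contain no escaped quotes.
json_field() {
  printf '%s' "$2" | tr -d '\n' |
    sed -n "s/.*\"$1\"[[:space:]]*:[[:space:]]*\"\([^\"]*\)\".*/\1/p"
}

# Hypothetical helper: succeed only if response $2 reports that profile $1 was deleted.
confirm_deleted() {
  [ "$(json_field type "$2")" = "user_profile_deleted" ] &&
    [ "$(json_field user_profile_id "$2")" = "$1" ]
}

response='{
  "id": "uprof_011CZkZCu8hGbp5mYRQgUmz9",
  "type": "user_profile_deleted",
  "user_profile_id": "uprof_011CZkZCu8hGbp5mYRQgUmz9"
}'

if confirm_deleted "uprof_011CZkZCu8hGbp5mYRQgUmz9" "$response"; then
  echo "deleted"   # prints "deleted" for the sample response
fi
```

The `sed` match keeps the sketch free of extra dependencies. Where a JSON parser is available, it is the safer choice (for example, `jq -r '.user_profile_id'`).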

## Example (Claude Platform on AWS)

```bash
# The x-amz-security-token header applies to temporary AWS credentials.
curl "https://aws-external-anthropic.$AWS_REGION.api.aws/v1/user_profiles/$USER_PROFILE_ID" \
    -X DELETE \
    -H 'anthropic-version: 2026-10-21' \
    --aws-sigv4 "aws:amz:$AWS_REGION:aws-external-anthropic" \
    --user "$AWS_ACCESS_KEY_ID:$AWS_SECRET_ACCESS_KEY" \
    -H "x-amz-security-token: $AWS_SESSION_TOKEN" \
    -H "anthropic-workspace-id: $ANTHROPIC_AWS_WORKSPACE_ID"
```

## Example (Google Cloud, Anthropic managed)

```bash
curl "https://claude.googleapis.com/v1/projects/$ANTHROPIC_GOOGLE_CLOUD_PROJECT/locations/global/claudeOrganization/invoke/v1/user_profiles/$USER_PROFILE_ID" \
    -X DELETE \
    -H 'anthropic-version: 2026-10-21' \
    -H "Authorization: Bearer $(gcloud auth application-default print-access-token)"
```